---
title: Adaptive thinking
url: https://platform.claude.com/docs/en/build-with-claude/thinking/adaptive
description: Claude determines for each request whether to think and how much. Steer it with effort and with your prompt.
featureMetadata:
  status: stable
  zdr:
    eligibility: eligible
    note: Restrictions apply to [Covered Models](https://platform.claude.com/docs/en/manage-claude/api-and-data-retention#model-specific-data-retention-requirements).
  supportedModels:
    - claude-fable-5-2
    - claude-mythos-5-2
    - claude-fable-5-1
    - claude-mythos-5-1
    - claude-fable-5
    - claude-mythos-5
    - claude-mythos-preview
    - claude-opus-5-6
    - claude-opus-5-5
    - claude-opus-5
    - claude-sonnet-5-6
    - claude-sonnet-5-5
    - claude-sonnet-5
    - claude-haiku-5-5
    - claude-opus-4-8
    - claude-opus-4-7
    - claude-opus-4-6
    - claude-sonnet-4-6
  supportedPlatforms:
    Claude API: stable
    Amazon Bedrock: stable
    Amazon Bedrock (bedrock-runtime): stable
    Claude Platform on AWS: stable
    Claude Models on Google Cloud (Anthropic managed): stable
    Claude Models on Google Cloud (Google managed): stable
    Microsoft Foundry: stable
---

Adaptive thinking lets Claude determine, for each request, whether to think and for how long. You set no token budget, so hard requests get the reasoning that they need and routine ones stay fast. It suits traffic that mixes hard and routine requests, and agent work where the need for reasoning changes from step to step.

## When to adjust adaptive thinking

Adjust adaptive thinking when you:

* See long reasoning on requests that don’t need it
* Get a fast, shallow answer to a request that needed care
* Have a conversation where only some turns are hard
* Call a model that answers without thinking unless you ask

By default, Claude thinks as much as the request and the model’s default effort call for. Keep that until your own tests show too much or too little thinking. Use [per-message effort](https://platform.claude.com/docs/en/build-with-claude/effort-per-message) when the right depth changes partway through a cached conversation.

## What adaptive thinking does

With adaptive thinking, Claude weighs how complex the input is and whether reasoning would improve the answer. A factual question can get no thinking block at all, while a multistep problem can get a long one. In one test at the default effort, a question about a capital city took 0–6 thinking tokens, and a pricing problem with two options took 90–163 thinking tokens.

Claude makes this decision again for every request. In a tool loop, it can think before the first tool call, after any tool result, or not at all, so your code has to handle responses with and without thinking blocks.
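
One way to handle both shapes is to select blocks by `type` instead of by position. This is a minimal sketch that works on content blocks as plain dictionaries. It assumes that a thinking block carries its text in a `thinking` field. The `split_content` helper and the sample content are hypothetical.

```python Python
def split_content(content):
    """Hypothetical helper: return (thinking, answer) from content blocks."""
    # Assumption: thinking blocks hold their text in a "thinking" field.
    thinking = [b.get("thinking", "") for b in content if b["type"] == "thinking"]
    answer = [b["text"] for b in content if b["type"] == "text"]
    return "".join(thinking), "".join(answer)


# Hypothetical content for a request where Claude thought first.
with_thinking = [
    {"type": "thinking", "thinking": "January 31 plus one month has no valid date."},
    {"type": "text", "text": "The target month is shorter than the current one."},
]

# Hypothetical content for a request where Claude answered directly.
without_thinking = [{"type": "text", "text": "Paris."}]

for content in (with_thinking, without_thinking):
    thinking, answer = split_content(content)
    print(bool(thinking), answer)
```

Reading `content[0]` as the answer would work for the second response and fail for the first.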

## Use adaptive thinking

Set `thinking` to `{"type": "adaptive"}`. The same request then works on models that think by default and on models that think only when asked.

<CodeGroup>
  ```bash cURL wrap
  # The token comes from ant auth login. A workload or key holder sends its own credential.
  curl https://api.anthropic.com/v1/messages \
    -H "Authorization: Bearer $(ant auth print-credentials --access-token)" \
    -H "anthropic-version: 2026-10-21" \
    -H "content-type: application/json" \
    -d '{
      "model": "claude-opus-5-6",
      "max_tokens": 16000,
      "thinking": {"type": "adaptive"},
      "messages": [{
        "role": "user",
        "content": "Our nightly job fails on the last day of some months, but not all. It adds one month to the current date. What is the likely bug?"
      }]
    }'
  ```

  ```bash CLI
  ant messages create <<'YAML'
  model: claude-opus-5-6
  max_tokens: 16000
  thinking:
    type: adaptive
  messages:
    - role: user
      content: >-
        Our nightly job fails on the last day of some months, but
        not all. It adds one month to the current date. What is the
        likely bug?
  YAML
  ```

  ```python Python
  import anthropic

  client = anthropic.Anthropic()

  prompt = (
      "Our nightly job fails on the last day of some months, but "
      "not all. It adds one month to the current date. What is the "
      "likely bug?"
  )

  response = client.messages.create(
      model="claude-opus-5-6",
      max_tokens=16000,
      thinking={"type": "adaptive"},
      messages=[{"role": "user", "content": prompt}],
  )

  for block in response.content:
      if block.type == "text":
          print(block.text)
  ```

  ```typescript TypeScript
  import Anthropic from "@anthropic-ai/sdk";

  const client = new Anthropic();

  const prompt =
    "Our nightly job fails on the last day of some months, but " +
    "not all. It adds one month to the current date. What is the " +
    "likely bug?";

  const response = await client.messages.create({
    model: "claude-opus-5-6",
    max_tokens: 16000,
    thinking: { type: "adaptive" },
    messages: [{ role: "user", content: prompt }]
  });

  for (const block of response.content) {
    if (block.type === "text") {
      console.log(block.text);
    }
  }
  ```

  ```csharp C#
  using Anthropic;
  using Anthropic.Models.Messages;

  AnthropicClient client = new();

  var prompt =
      "Our nightly job fails on the last day of some months, but "
      + "not all. It adds one month to the current date. What is the "
      + "likely bug?";

  var response = await client.Messages.Create(new MessageCreateParams
  {
      Model = Model.ClaudeOpus5_6,
      MaxTokens = 16000,
      Thinking = new ThinkingConfigAdaptive(),
      Messages = [new UserMessageParam { Content = prompt }],
  });

  foreach (var block in response.Content)
  {
      if (block.TryPickText(out var text))
      {
          Console.WriteLine(text.Text);
      }
  }
  ```

  ```go Go
  package main

  import (
  	"context"
  	"fmt"
  	"log"

  	"github.com/anthropics/anthropic-sdk-go/v2"
  )

  func main() {
  	client := anthropic.NewClient()

  	prompt := "Our nightly job fails on the last day of some months, but " +
  		"not all. It adds one month to the current date. What is the " +
  		"likely bug?"

  	ctx := context.Background()
  	response, err := client.Messages.New(ctx, anthropic.MessageNewParams{
  		Model:     anthropic.ModelClaudeOpus5_6,
  		MaxTokens: 16000,
  		Thinking: anthropic.ThinkingConfigParamUnion{
  			OfAdaptive: &anthropic.ThinkingConfigAdaptiveParam{},
  		},
  		Messages: []anthropic.MessageParam{
  			anthropic.NewUserMessage(anthropic.NewTextBlock(prompt)),
  		},
  	})
  	if err != nil {
  		log.Fatal(err)
  	}

  	// Print the text blocks and skip the other block types
  	for _, block := range response.Content {
  		if text, ok := block.AsAny().(anthropic.TextBlock); ok {
  			fmt.Println(text.Text)
  		}
  	}
  }
  ```

  ```java Java
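  import com.anthropic.client.AnthropicClient;
  import com.anthropic.client.okhttp.AnthropicOkHttpClient;
  import com.anthropic.models.messages.Message;
  import com.anthropic.models.messages.MessageCreateParams;
  import com.anthropic.models.messages.Model;
  import com.anthropic.models.messages.ThinkingConfigAdaptive;

  void main() {
      AnthropicClient client = AnthropicOkHttpClient.fromEnv();

      String prompt = "Our nightly job fails on the last day of some months, "
          + "but not all. It adds one month to the current date. What is the "
          + "likely bug?";

      MessageCreateParams params = MessageCreateParams.builder()
          .model(Model.CLAUDE_OPUS_5_6)
          .maxTokens(16000L)
          .thinking(ThinkingConfigAdaptive.builder().build())
          .addUserMessage(prompt)
          .build();

      Message response = client.messages().create(params);

      // Print the text blocks and skip the other block types
      for (var block : response.content()) {
          block.text().ifPresent(text -> IO.println(text.text()));
      }
  }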
  ```

  ```php PHP
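  <?php

  require_once __DIR__ . '/vendor/autoload.php';

  use Anthropic\Client;
  use Anthropic\Messages\Model;

  $client = new Client();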

  $prompt = 'Our nightly job fails on the last day of some months, but '
      . 'not all. It adds one month to the current date. What is the '
      . 'likely bug?';

  $response = $client->messages->create(
      model: Model::CLAUDE_OPUS_5_6,
      maxTokens: 16000,
      thinking: ['type' => 'adaptive'],
      messages: [['role' => 'user', 'content' => $prompt]],
  );

  foreach ($response->content as $block) {
      if ($block instanceof \Anthropic\Messages\TextBlock) {
          echo $block->text, PHP_EOL;
      }
  }
  ```

  ```ruby Ruby
  require "anthropic"

  client = Anthropic::Client.new

  prompt = "Our nightly job fails on the last day of some months, but " \
    "not all. It adds one month to the current date. What is the " \
    "likely bug?"

  response = client.messages.create(
    model: Anthropic::Model::CLAUDE_OPUS_5_6,
    max_tokens: 16_000,
    thinking: {type: :adaptive},
    messages: [{role: "user", content: prompt}]
  )

  response.content.each do |block|
    puts block.text if block.is_a?(Anthropic::Models::TextBlock)
  end
  ```

  ```rust Rust
  let client = Client::from_env()?;

  let prompt = "Our nightly job fails on the last day of some months, but \
      not all. It adds one month to the current date. What is the \
      likely bug?";

  let params = MessageCreateParams::builder()
      .model(Model::ClaudeOpus5_6)
      .max_tokens(16_000)
      .messages([MessageParam::user(prompt)])
      .thinking(ThinkingConfigAdaptive::new())
      .build();
  let response = client.messages().create(params).await?;

  // text() joins the text blocks and skips the other block types
  println!("{}", response.text());
  ```
</CodeGroup>

## Set how readily Claude thinks

Set [effort](https://platform.claude.com/docs/en/build-with-claude/effort) first, because it’s the main control. Each level changes how often Claude thinks and how deeply. No level guarantees a thinking block.

| Effort | How Claude thinks |
| ----- | ----- |
| `low` | As little as possible. It skips thinking where speed matters most. |
| `medium` | A moderate amount. It can skip thinking on routine questions. |
| `high` | On most requests that gain from it, and deeply on complex ones. |
| `xhigh` | More readily and more deeply than at `high`, for long exploration. |
| `max` | The most readily and the most deeply, with no limit on length apart from `max_tokens`. |
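
The levels in the table can be combined with adaptive thinking in one request body. This minimal sketch assumes that effort goes in `output_config.effort` and that the model accepts the level you pass. Check both against the effort page. The `build_request` helper is hypothetical.

```python Python
import json

# The five levels from the table, from least to most thinking.
EFFORT_LEVELS = ("low", "medium", "high", "xhigh", "max")


def build_request(prompt, effort, max_tokens=16000):
    """Hypothetical helper: build a Messages API request body."""
    if effort not in EFFORT_LEVELS:
        raise ValueError(f"unknown effort level: {effort}")
    return {
        "model": "claude-opus-5-6",
        "max_tokens": max_tokens,
        "thinking": {"type": "adaptive"},
        # Assumption: effort is set through output_config.effort.
        "output_config": {"effort": effort},
        "messages": [{"role": "user", "content": prompt}],
    }


request = build_request("What is the capital of France?", "low")
print(json.dumps(request, indent=2))
```

The `thinking` value stays the same at every level. Only the effort changes.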

## Steer thinking from the prompt

Add guidance to the prompt when Claude still thinks too little or too much at the effort level that you chose. A line in the system prompt applies to every turn. This line asks for more thinking.

```text System wrap
This task involves multistep reasoning. Think carefully before responding.
```

This line asks for less thinking.<sup>[1](https://platform.claude.com/docs/en/build-with-claude/thinking/adaptive#user-content-fn-less)</sup>

```text System wrap
Thinking adds latency and should only be used when it will meaningfully improve answer quality, typically for problems that require multistep reasoning. When in doubt, respond directly.
```
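
Either line can be appended to an existing system prompt. This is a minimal sketch. The `with_guidance` helper, the `"more"` and `"less"` keys, and the base prompt are hypothetical, and the guidance text is copied from the two examples above.

```python Python
# Guidance text from the two system prompt examples; the keys are hypothetical.
GUIDANCE = {
    "more": (
        "This task involves multistep reasoning. "
        "Think carefully before responding."
    ),
    "less": (
        "Thinking adds latency and should only be used when it will "
        "meaningfully improve answer quality, typically for problems that "
        "require multistep reasoning. When in doubt, respond directly."
    ),
}


def with_guidance(base_system, direction):
    """Hypothetical helper: append thinking guidance to a system prompt."""
    return f"{base_system}\n\n{GUIDANCE[direction]}"


request = {
    "model": "claude-opus-5-6",
    "max_tokens": 16000,
    "thinking": {"type": "adaptive"},
    # Hypothetical base prompt for a support app.
    "system": with_guidance("You answer billing questions.", "less"),
    "messages": [{"role": "user", "content": "When is my invoice due?"}],
}
print(request["system"])
```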

To steer one turn, end the user message with `Please think hard before responding.` or `Answer directly without deliberating.` Because the instruction is in the newest message, the cached prompt before it stays unchanged.
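
Per-turn steering might look like this minimal sketch, which adds the instruction only to the new message and leaves earlier messages untouched. The `add_user_turn` helper, the `"hard"` and `"direct"` keys, and the history are hypothetical.

```python Python
# Steering sentences from the paragraph above; the keys are hypothetical.
SUFFIXES = {
    "hard": "Please think hard before responding.",
    "direct": "Answer directly without deliberating.",
}


def add_user_turn(history, text, steer=None):
    """Hypothetical helper: return history plus one new user message."""
    if steer is not None:
        text = f"{text}\n\n{SUFFIXES[steer]}"
    # Build a new list so the earlier messages are not modified.
    return [*history, {"role": "user", "content": text}]


history = [
    {"role": "user", "content": "Summarize the incident report."},
    {"role": "assistant", "content": "The nightly job failed on January 31."},
]
messages = add_user_turn(history, "Find the root cause.", steer="hard")
print(messages[-1]["content"])
```

On later turns, keep the steered message exactly as you sent it so that the earlier part of the conversation still matches what was cached.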

When you ask for only a number at `low` or `medium` effort, Claude Opus 5.6 occasionally skips steps and miscalculates. To prevent that, [have the model work out calculations](https://platform.claude.com/docs/en/build-with-claude/prompt-engineering/prompting-claude-opus-5-6#quick-calculations).

On Claude Sonnet 5.6, asking for a direct answer can cause mistakes in multistep calculations. To reduce that model’s thinking, start the conversation with the [system prompt text from its prompting guide](https://platform.claude.com/docs/en/build-with-claude/prompt-engineering/prompting-claude-sonnet-5-6#migrate-from-thinking-off).
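
If your app calls several models, the model-specific notes on this page can be kept in one place. This minimal sketch maps a model ID to the way of reducing thinking that this section and its footnote suggest. The function name and return labels are hypothetical.

```python Python
# Models where, per the footnote, a prompt doesn't reliably reduce thinking.
PROMPT_UNRELIABLE = {"claude-fable-5-2", "claude-sonnet-5-5", "claude-haiku-5-5"}


def how_to_think_less(model):
    """Hypothetical helper: pick a way to reduce thinking for a model."""
    if model in PROMPT_UNRELIABLE:
        return "lower_effort"
    if model == "claude-sonnet-5-6":
        # Use the system prompt text from that model's prompting guide.
        return "prompting_guide_text"
    # Assumption: other models respond to general prompt guidance.
    return "prompt_guidance"


for model in ("claude-haiku-5-5", "claude-sonnet-5-6", "claude-opus-5-6"):
    print(model, how_to_think_less(model))
```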

## Check how much Claude thought

Read `usage.output_tokens_details.thinking_tokens` in the response. Track it across a sample of real traffic to see how a change to effort or to the prompt affected thinking.

```json Response
{
  "usage": {
    "output_tokens": 505,
    "output_tokens_details": {
      "thinking_tokens": 163
    }
  }
}
```
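
A sample of responses can be reduced to a few numbers, as in this minimal sketch. `output_tokens` includes thinking tokens, and `output_tokens_details` can be null, which the sketch counts as 0. The helper names and the second response are hypothetical. The first response uses the usage values above.

```python Python
def thinking_tokens(response):
    """Hypothetical helper: read thinking tokens from a response body."""
    # The details object can be null; count that as 0.
    details = response["usage"].get("output_tokens_details") or {}
    return details.get("thinking_tokens", 0)


def summarize(responses):
    """Hypothetical helper: summarize thinking over a non-empty sample."""
    counts = [thinking_tokens(r) for r in responses]
    output = sum(r["usage"]["output_tokens"] for r in responses)
    return {
        "think_rate": sum(c > 0 for c in counts) / len(counts),
        "mean_thinking_tokens": sum(counts) / len(counts),
        # output_tokens includes thinking tokens.
        "thinking_share": sum(counts) / output,
    }


sample = [
    {"usage": {"output_tokens": 505, "output_tokens_details": {"thinking_tokens": 163}}},
    {"usage": {"output_tokens": 40, "output_tokens_details": {"thinking_tokens": 0}}},  # hypothetical response with no thinking
]
print(summarize(sample))
```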

## Best practices

* **Measure before you ship:** Run the same requests with and without a change. Compare how often Claude thinks, output tokens, latency, and answer quality.
* **Prefer effort to wording:** Effort levels are calibrated, while prompts are sensitive to exact words. If you steer from the prompt and one phrasing has no effect, use a more direct one. Asking for less thinking can lower quality on tasks that need it.
* **Leave room in the output limit:** Thinking counts toward `max_tokens`. At `high` effort and higher, Claude is more likely to use all of it, so set the limit high enough for both the thinking and the answer.
* **Expect less thinking in long conversations:** Thinking for each request tends to drop as a conversation grows, so steer a late, hard turn from the prompt.
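
The first and third practices can be checked with one comparison, as in this minimal sketch. It assumes that you log one record per request and grade answers yourself, and that a response cut off by the output limit reports a `stop_reason` of `max_tokens`. The record fields, helper names, and numbers are hypothetical.

```python Python
def metrics(runs):
    """Hypothetical helper: average each metric over a non-empty list of runs."""
    n = len(runs)
    return {
        "think_rate": sum(r["thinking_tokens"] > 0 for r in runs) / n,
        "output_tokens": sum(r["output_tokens"] for r in runs) / n,
        "latency_s": sum(r["latency_s"] for r in runs) / n,
        "accuracy": sum(r["correct"] for r in runs) / n,
        # Assumption: truncated responses report stop_reason "max_tokens".
        "truncated": sum(r["stop_reason"] == "max_tokens" for r in runs) / n,
    }


def compare(baseline, variant):
    """Hypothetical helper: variant minus baseline for each metric."""
    before, after = metrics(baseline), metrics(variant)
    return {name: after[name] - before[name] for name in before}


def run(thinking, output, latency, correct, stop="end_turn"):
    """Build one hypothetical log record."""
    return {
        "thinking_tokens": thinking,
        "output_tokens": output,
        "latency_s": latency,
        "correct": correct,
        "stop_reason": stop,
    }


# Made-up records for the same two requests, without and with a change.
baseline = [run(120, 400, 6.0, True), run(0, 50, 1.0, True)]
variant = [run(40, 200, 3.0, False), run(0, 50, 1.0, True)]
print(compare(baseline, variant))
```

In these made-up records, the change lowers latency and output tokens but also lowers accuracy, which is the trade-off to look for before you ship.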

## Considerations

* **Fixed budgets:** Adaptive thinking takes no `budget_tokens`. To move code that sets one, follow [Extended thinking migration](https://platform.claude.com/docs/en/build-with-claude/extended-thinking/migration).
* **Forced tool calls:** When `tool_choice` forces a call, the response starts with the call and has no thinking. Some models reject [forced tool use](https://platform.claude.com/docs/en/agents-and-tools/tool-use/define-tools#forcing-tool-use).
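
Both considerations can be checked on the request body before you send it. This minimal sketch covers only the `thinking` field, not the full migration. It assumes that fixed-budget requests use `{"type": "enabled", "budget_tokens": N}` and that the `tool_choice` types `any` and `tool` force a call. The helper names are hypothetical.

```python Python
def to_adaptive(request):
    """Hypothetical helper: replace a fixed thinking budget with adaptive."""
    updated = dict(request)  # shallow copy, so the input is not modified
    # Assumption: fixed budgets use the "enabled" thinking type.
    if updated.get("thinking", {}).get("type") == "enabled":
        updated["thinking"] = {"type": "adaptive"}  # drops budget_tokens
    return updated


def forces_tool_call(request):
    """Hypothetical helper: True when tool_choice forces a call."""
    # Assumption: "any" and "tool" are the types that force a call.
    return request.get("tool_choice", {}).get("type") in {"any", "tool"}


old_request = {
    "model": "claude-opus-4-6",
    "max_tokens": 16000,
    "thinking": {"type": "enabled", "budget_tokens": 8000},
    "tool_choice": {"type": "any"},
}
new_request = to_adaptive(old_request)
if forces_tool_call(new_request):
    print("Expect no thinking before the tool call.")
```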

## Learn more

<CardGroup cols={2}>
  <Card title="Work with thinking blocks" icon="book" href="https://platform.claude.com/cookbook/extended-thinking-extended-thinking">
    Use adaptive thinking, read and stream Claude’s reasoning, and count the tokens that it takes.
  </Card>

  <Card title="Use thinking with tools" icon="book" href="https://platform.claude.com/cookbook/extended-thinking-extended-thinking-with-tool-use">
    Combine adaptive thinking with one or several tool calls, and pass thinking blocks back correctly.
  </Card>
</CardGroup>

## Availability

Adaptive thinking is available on select models. It is eligible for zero data retention and HIPAA readiness.

### API support

* **[Messages API](https://platform.claude.com/docs/en/build-with-claude/working-with-messages)**: On by default. `thinking: {"type": "disabled"}` turns it off on models that accept that value. Where it is off by default, set `thinking` to `adaptive`.
* **[Managed Agents](https://platform.claude.com/docs/en/managed-agents/overview)**: Always on.

#### Claude API

| API | Status | Models |
| ----- | ----- | ----- |
| [Messages API](https://platform.claude.com/docs/en/build-with-claude/working-with-messages) | Available | [Claude Fable 5.2](https://platform.claude.com/docs/en/models/fable-5-2/overview), [Claude Mythos 5.2](https://platform.claude.com/docs/en/models/mythos-5-2/overview), [Claude Fable 5.1](https://platform.claude.com/docs/en/models/fable-5-1/overview), [Claude Mythos 5.1](https://platform.claude.com/docs/en/models/mythos-5-1/overview), [Claude Fable 5](https://platform.claude.com/docs/en/models/fable-5/overview), [Claude Mythos 5](https://platform.claude.com/docs/en/models/mythos-5/overview), Claude Mythos Preview, [Claude Opus 5.6](https://platform.claude.com/docs/en/models/opus-5-6/overview), [Claude Opus 5.5](https://platform.claude.com/docs/en/models/opus-5-5/overview), [Claude Opus 5](https://platform.claude.com/docs/en/models/opus-5/overview), [Claude Opus 4.8](https://platform.claude.com/docs/en/models/opus-4-8/overview), [Claude Opus 4.7](https://platform.claude.com/docs/en/models/opus-4-7/overview), [Claude Opus 4.6](https://platform.claude.com/docs/en/models/opus-4-6/overview), [Claude Sonnet 5.6](https://platform.claude.com/docs/en/models/sonnet-5-6/overview), [Claude Sonnet 5.5](https://platform.claude.com/docs/en/models/sonnet-5-5/overview), [Claude Sonnet 5](https://platform.claude.com/docs/en/models/sonnet-5/overview), [Claude Sonnet 4.6](https://platform.claude.com/docs/en/models/sonnet-4-6/overview), [Claude Haiku 5.5](https://platform.claude.com/docs/en/models/haiku-5-5/overview) |
| [Managed Agents](https://platform.claude.com/docs/en/managed-agents/overview) | Available | Claude Fable 5.2, Claude Mythos 5.2, Claude Fable 5.1, Claude Mythos 5.1, Claude Fable 5, Claude Mythos 5, Claude Mythos Preview, Claude Opus 5.6, Claude Opus 5.5, Claude Opus 5, Claude Opus 4.8, Claude Opus 4.7, Claude Opus 4.6, Claude Sonnet 5.6, Claude Sonnet 5.5, Claude Sonnet 5, Claude Sonnet 4.6, Claude Haiku 5.5 |

#### [Amazon Bedrock](https://platform.claude.com/docs/en/build-with-claude/claude-in-amazon-bedrock)

| API | Status | Models |
| ----- | ----- | ----- |
| [Messages API](https://platform.claude.com/docs/en/build-with-claude/working-with-messages) | Available | Claude Fable 5.1, Claude Mythos 5.1, Claude Fable 5, Claude Mythos 5, Claude Opus 5.5, Claude Opus 5, Claude Opus 4.8, Claude Opus 4.7, Claude Sonnet 5.5, Claude Sonnet 5, Claude Haiku 5.5 |

#### [Amazon Bedrock (bedrock-runtime)](https://platform.claude.com/docs/en/build-with-claude/claude-on-amazon-bedrock-legacy)

| API | Status | Models |
| ----- | ----- | ----- |
| [Messages API](https://platform.claude.com/docs/en/build-with-claude/working-with-messages) | Available | Claude Fable 5.2, Claude Mythos 5.2, Claude Fable 5.1, Claude Mythos 5.1, Claude Fable 5, Claude Opus 5.6, Claude Opus 5.5, Claude Opus 5, Claude Opus 4.8, Claude Opus 4.7, Claude Opus 4.6, Claude Sonnet 5.6, Claude Sonnet 5.5, Claude Sonnet 5, Claude Sonnet 4.6, Claude Haiku 5.5 |

#### [Claude Platform on AWS](https://platform.claude.com/docs/en/build-with-claude/claude-platform-on-aws)

| API | Status | Models |
| ----- | ----- | ----- |
| [Messages API](https://platform.claude.com/docs/en/build-with-claude/working-with-messages) | Available | Claude Fable 5.2, Claude Fable 5.1, Claude Fable 5, Claude Opus 5.6, Claude Opus 5.5, Claude Opus 5, Claude Opus 4.8, Claude Opus 4.7, Claude Opus 4.6, Claude Sonnet 5.6, Claude Sonnet 5.5, Claude Sonnet 5, Claude Sonnet 4.6, Claude Haiku 5.5 |
| [Managed Agents](https://platform.claude.com/docs/en/managed-agents/overview) | Available | Claude Fable 5.2, Claude Fable 5.1, Claude Fable 5, Claude Opus 5.6, Claude Opus 5.5, Claude Opus 5, Claude Opus 4.8, Claude Opus 4.7, Claude Opus 4.6, Claude Sonnet 5.6, Claude Sonnet 5.5, Claude Sonnet 5, Claude Sonnet 4.6, Claude Haiku 5.5 |

#### [Claude Models on Google Cloud (Anthropic managed)](https://platform.claude.com/docs/en/build-with-claude/claude-models-on-google-cloud/anthropic-managed)

| API | Status | Models |
| ----- | ----- | ----- |
| [Messages API](https://platform.claude.com/docs/en/build-with-claude/working-with-messages) | Available | Claude Fable 5.2, Claude Mythos 5.2, Claude Fable 5.1, Claude Mythos 5.1, Claude Fable 5, Claude Mythos 5, Claude Opus 5.6, Claude Opus 5.5, Claude Opus 5, Claude Opus 4.8, Claude Opus 4.7, Claude Opus 4.6, Claude Sonnet 5.6, Claude Sonnet 5.5, Claude Sonnet 5, Claude Sonnet 4.6, Claude Haiku 5.5 |
| [Managed Agents](https://platform.claude.com/docs/en/managed-agents/overview) | Available | Claude Fable 5.2, Claude Mythos 5.2, Claude Fable 5.1, Claude Mythos 5.1, Claude Fable 5, Claude Mythos 5, Claude Opus 5.6, Claude Opus 5.5, Claude Opus 5, Claude Opus 4.8, Claude Opus 4.7, Claude Opus 4.6, Claude Sonnet 5.6, Claude Sonnet 5.5, Claude Sonnet 5, Claude Sonnet 4.6, Claude Haiku 5.5 |

#### [Claude Models on Google Cloud (Google managed)](https://platform.claude.com/docs/en/build-with-claude/claude-models-on-google-cloud/google-managed), [Microsoft Foundry (hosted on Anthropic)](https://platform.claude.com/docs/en/build-with-claude/claude-in-microsoft-foundry)

| API | Status | Models |
| ----- | ----- | ----- |
| [Messages API](https://platform.claude.com/docs/en/build-with-claude/working-with-messages) | Available | Claude Fable 5.2, Claude Mythos 5.2, Claude Fable 5.1, Claude Mythos 5.1, Claude Fable 5, Claude Mythos 5, Claude Opus 5.6, Claude Opus 5.5, Claude Opus 5, Claude Opus 4.8, Claude Opus 4.7, Claude Opus 4.6, Claude Sonnet 5.6, Claude Sonnet 5.5, Claude Sonnet 5, Claude Sonnet 4.6, Claude Haiku 5.5 |

#### [Microsoft Foundry (hosted on Azure)](https://platform.claude.com/docs/en/build-with-claude/claude-in-microsoft-foundry)

| API | Status | Models |
| ----- | ----- | ----- |
| [Messages API](https://platform.claude.com/docs/en/build-with-claude/working-with-messages) | Available | Claude Opus 5.5, Claude Opus 5, Claude Opus 4.8, Claude Sonnet 5.6, Claude Sonnet 5.5, Claude Sonnet 5, Claude Haiku 5.5 |

### Data handling

[Data handling overview](https://platform.claude.com/docs/en/manage-claude/api-and-data-retention#feature-eligibility)

| Item | Zero data retention | HIPAA |
| ----- | ----- | ----- |
| Status | Eligible (restrictions apply to [Covered Models](https://platform.claude.com/docs/en/manage-claude/api-and-data-retention#model-specific-data-retention-requirements)) | Eligible |

Applicable endpoints:

* `/v1/messages`

For each model’s default thinking setting, see [Thinking configuration](https://platform.claude.com/docs/en/build-with-claude/thinking/reference/configuration).

## Footnotes

1. On Claude Fable 5.2, Claude Sonnet 5.5, and Claude Haiku 5.5, a prompt doesn’t reliably reduce thinking. Lower [effort](https://platform.claude.com/docs/en/build-with-claude/effort) instead. [↩](https://platform.claude.com/docs/en/build-with-claude/thinking/adaptive#user-content-fnref-less)