---
title: Interleaved thinking
url: https://platform.claude.com/docs/en/build-with-claude/thinking/interleaved
description: Claude thinks between tool calls, so that each step builds on what the last result showed.
featureMetadata:
  betaHeader: interleaved-thinking-2025-05-14
  zdr:
    eligibility: eligible
    note: Restrictions apply to [Covered Models](https://platform.claude.com/docs/en/manage-claude/api-and-data-retention#model-specific-data-retention-requirements).
  supportedModels:
    - claude-fable-5-2
    - claude-mythos-5-2
    - claude-fable-5-1
    - claude-mythos-5-1
    - claude-fable-5
    - claude-mythos-5
    - claude-mythos-preview
    - claude-opus-5-6
    - claude-opus-5-5
    - claude-opus-5
    - claude-sonnet-5-6
    - claude-sonnet-5-5
    - claude-sonnet-5
    - claude-haiku-5-5
    - claude-haiku-4-5-20251001
    - claude-opus-4-8
    - claude-opus-4-7
    - claude-opus-4-6
    - claude-sonnet-4-6
    - claude-opus-4-5-20251101
  supportedPlatforms:
    Claude API:
      availability: stable
      note: Claude Opus 4.5 and Claude Haiku 4.5 interleave only with the deprecated extended thinking and the beta. See [Interleaving by model](https://platform.claude.com/docs/en/build-with-claude/extended-thinking/reference#interleaving-by-model).
    Amazon Bedrock:
      availability: stable
      note: Claude Opus 4.5 and Claude Haiku 4.5 interleave only with the deprecated extended thinking and the beta. See [Interleaving by model](https://platform.claude.com/docs/en/build-with-claude/extended-thinking/reference#interleaving-by-model).
    Amazon Bedrock (bedrock-runtime):
      availability: stable
      note: Claude Opus 4.5 and Claude Haiku 4.5 interleave only with the deprecated extended thinking and the beta. See [Interleaving by model](https://platform.claude.com/docs/en/build-with-claude/extended-thinking/reference#interleaving-by-model).
    Claude Platform on AWS:
      availability: stable
      note: Claude Opus 4.5 and Claude Haiku 4.5 interleave only with the deprecated extended thinking and the beta. See [Interleaving by model](https://platform.claude.com/docs/en/build-with-claude/extended-thinking/reference#interleaving-by-model).
    Claude Models on Google Cloud (Anthropic managed):
      availability: stable
      note: Claude Opus 4.5 and Claude Haiku 4.5 interleave only with the deprecated extended thinking and the beta. See [Interleaving by model](https://platform.claude.com/docs/en/build-with-claude/extended-thinking/reference#interleaving-by-model).
    Claude Models on Google Cloud (Google managed):
      availability: stable
      note: Claude Opus 4.5 and Claude Haiku 4.5 interleave only with the deprecated extended thinking and the beta. See [Interleaving by model](https://platform.claude.com/docs/en/build-with-claude/extended-thinking/reference#interleaving-by-model).
    Microsoft Foundry:
      availability: stable
      note: Claude Opus 4.5 and Claude Haiku 4.5 interleave only with the deprecated extended thinking and the beta. See [Interleaving by model](https://platform.claude.com/docs/en/build-with-claude/extended-thinking/reference#interleaving-by-model).
---

**API support**: Usage differs by product.

* **Messages API**: On by default. Part of adaptive thinking.
* **Managed Agents**: Always on. Part of adaptive thinking, which Managed Agents sets.

Interleaved thinking is thinking that happens between tool calls. After a tool returns, Claude can reason about the result before it makes the next call or answers. This lets an agent adjust its plan to what it finds instead of following the plan it started with.

## When interleaved thinking affects you

Interleaved thinking matters when you:

* Build an agent whose next step depends on what a tool returns
* See reasoning appear partway through a loop of tool calls
* Set output limits or estimate cost for a task with many tool calls

If you want to show users a status line between calls rather than Claude's reasoning, use [progress updates](https://platform.claude.com/docs/en/build-with-claude/thinking/progress-updates) instead.

## What interleaved thinking does

Without interleaved thinking, Claude thinks once, at the start of its turn. With it, Claude can think again after each tool result. Interleaved thinking is part of [adaptive thinking](https://platform.claude.com/docs/en/build-with-claude/thinking/adaptive), so Claude determines when a result needs more thought. Claude can chain tool calls with or without interleaved thinking. What changes is where the thinking appears.
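
The difference shows up in the order of content blocks. This minimal sketch reduces each message to its role and block types, then counts how often thinking follows a tool result. Both transcripts and the `thinking_after_results` helper are hypothetical, and a real response can skip thinking after any result.

```python
# Hypothetical, simplified transcripts: each entry is (role, block types).
THINK_ONCE = [
    ("user", ["text"]),
    ("assistant", ["thinking", "tool_use"]),
    ("user", ["tool_result"]),
    ("assistant", ["tool_use"]),
    ("user", ["tool_result"]),
    ("assistant", ["text"]),
]
INTERLEAVED = [
    ("user", ["text"]),
    ("assistant", ["thinking", "tool_use"]),
    ("user", ["tool_result"]),
    ("assistant", ["thinking", "tool_use"]),
    ("user", ["tool_result"]),
    ("assistant", ["thinking", "text"]),
]


def thinking_after_results(transcript):
    """Hypothetical helper: count responses that think after a tool result."""
    return sum(
        1
        # Pair each message with the message that came before it.
        for (_, previous), (role, blocks) in zip(transcript, transcript[1:])
        if role == "assistant" and "tool_result" in previous and "thinking" in blocks
    )


print(thinking_after_results(THINK_ONCE))  # 0
print(thinking_after_results(INTERLEAVED))  # 2
```

Both transcripts make the same two tool calls. Only the placement of the thinking blocks differs.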

![Two lanes: one thinks only before the first tool call, and the other also thinks after each result](https://platform.claude.com/docs/images/interleaved-thinking-lanes.svg)

The figure shows two lanes side by side, Thinking once and Interleaved thinking, in four steps. The example is fictional.

1. The user asks whether product MUG-7 will sell out before a reorder lands.
2. In both lanes, Claude thinks, then calls `get_record` for MUG-7. The result shows a stock of 140 and weekly sales of 20, 35, and 61.
3. The first lane calls `get_record` for supplier SUP-2 at once. The second lane first notes that sales are climbing, so an average would be too low, and then makes the same call. The lead time is 2 weeks.
4. The first lane answers that stock should last the 2 weeks. The second lane reasons that 2 more weeks of this growth would need more than 140 units, and answers that the product is likely to sell out in the second week.
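
The arithmetic below shows why the two lanes can disagree. The stock, sales, and lead time come from the figure. Both forecasting methods are assumptions made for this sketch (a flat average, and the latest week-over-week growth rate carried forward), not a record of how Claude reasons.

```python
from itertools import accumulate

stock = 140
weekly_sales = [20, 35, 61]
lead_time_weeks = 2

# Assumption for lane 1: demand stays at the average of past weeks.
average = sum(weekly_sales) / len(weekly_sales)
flat_demand = average * lead_time_weeks

# Assumption for lane 2: the latest growth rate (61 / 35) continues.
growth = weekly_sales[-1] / weekly_sales[-2]
forecast = [
    weekly_sales[-1] * growth**week for week in range(1, lead_time_weeks + 1)
]
cumulative = list(accumulate(forecast))

# First week in which cumulative demand exceeds stock, or None if stock lasts.
sell_out_week = next(
    (week for week, total in enumerate(cumulative, start=1) if total > stock),
    None,
)

print(round(flat_demand))  # 77
print([round(total) for total in cumulative])  # [106, 292]
print(sell_out_week)  # 2
```

The average predicts about 77 units, well under the stock of 140. The growth forecast passes 140 during the second week.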

## Read thinking between tool calls

Set `display` to `"summarized"` and read the thinking blocks in each response of the loop. The following request sends a tool result back to Claude, so the response can start with thinking about that result.

<CodeGroup>
  ```bash cURL wrap
  # The token comes from ant auth login. A workload or key holder sends its own credential.
  curl https://api.anthropic.com/v1/messages \
    -H "Authorization: Bearer $(ant auth print-credentials --access-token)" \
    -H "anthropic-version: 2026-10-21" \
    -H "content-type: application/json" \
    -d '{
      "model": "claude-opus-5-6",
      "max_tokens": 16000,
      "thinking": {"type": "adaptive", "display": "summarized"},
      "tools": [{
        "name": "get_record",
        "description": "Get a product or supplier record by ID.",
        "input_schema": {
          "type": "object",
          "properties": {"id": {"type": "string"}},
          "required": ["id"]
        }
      }],
      "messages": [
        {"role": "user", "content": "Will product MUG-7 sell out before a reorder lands?"},
        {"role": "assistant", "content": [{
          "type": "tool_use",
          "id": "toolu_01D7FLrfh4GYq7yT1ULFeyMV",
          "name": "get_record",
          "input": {"id": "MUG-7"}
        }]},
        {"role": "user", "content": [{
          "type": "tool_result",
          "tool_use_id": "toolu_01D7FLrfh4GYq7yT1ULFeyMV",
          "content": "stock: 140, sales by week: 20, 35, 61, suppliers: SUP-2, SUP-5"
        }]}
      ]
    }'
  ```

  ```bash CLI wrap
  ant messages create <<'YAML'
  model: claude-opus-5-6
  max_tokens: 16000
  thinking:
    type: adaptive
    display: summarized
  tools:
    - name: get_record
      description: Get a product or supplier record by ID.
      input_schema:
        type: object
        properties:
          id: {type: string}
        required: [id]
  messages:
    - role: user
      content: Will product MUG-7 sell out before a reorder lands?
    - role: assistant
      content:
        - type: tool_use
          id: toolu_01D7FLrfh4GYq7yT1ULFeyMV
          name: get_record
          input: {id: MUG-7}
    - role: user
      content:
        - type: tool_result
          tool_use_id: toolu_01D7FLrfh4GYq7yT1ULFeyMV
          content: "stock: 140, sales by week: 20, 35, 61, suppliers: SUP-2, SUP-5"
  YAML
  ```

  ```python Python
  import anthropic

  client = anthropic.Anthropic()

  tool_use_id = "toolu_01D7FLrfh4GYq7yT1ULFeyMV"

  response = client.messages.create(
      model="claude-opus-5-6",
      max_tokens=16000,
      thinking={"type": "adaptive", "display": "summarized"},
      tools=[
          {
              "name": "get_record",
              "description": "Get a product or supplier record by ID.",
              "input_schema": {
                  "type": "object",
                  "properties": {"id": {"type": "string"}},
                  "required": ["id"],
              },
          }
      ],
      messages=[
          {
              "role": "user",
              "content": "Will product MUG-7 sell out before a reorder lands?",
          },
          # Claude's first response. Send it back whole, with any thinking
          # blocks.
          {
              "role": "assistant",
              "content": [
                  {
                      "type": "tool_use",
                      "id": tool_use_id,
                      "name": "get_record",
                      "input": {"id": "MUG-7"},
                  }
              ],
          },
          {
              "role": "user",
              "content": [
                  {
                      "type": "tool_result",
                      "tool_use_id": tool_use_id,
                      "content": "stock: 140, sales by week: 20, 35, 61, "
                      "suppliers: SUP-2, SUP-5",
                  }
              ],
          },
      ],
  )

  for block in response.content:
      match block.type:
          case "thinking" if block.thinking:
              print(f"Thinking: {block.thinking}")
          case "tool_use":
              print(f"Tool call: {block.name}")
          case "text":
              print(block.text)
  ```

  ```typescript TypeScript
  import Anthropic from "@anthropic-ai/sdk";

  const client = new Anthropic();

  const toolUseId = "toolu_01D7FLrfh4GYq7yT1ULFeyMV";

  const response = await client.messages.create({
    model: "claude-opus-5-6",
    max_tokens: 16000,
    thinking: { type: "adaptive", display: "summarized" },
    tools: [
      {
        name: "get_record",
        description: "Get a product or supplier record by ID.",
        input_schema: {
          type: "object",
          properties: { id: { type: "string" } },
          required: ["id"]
        }
      }
    ],
    messages: [
      {
        role: "user",
        content: "Will product MUG-7 sell out before a reorder lands?"
      },
      // Claude's first response. Send it back whole, with any thinking blocks.
      {
        role: "assistant",
        content: [
          {
            type: "tool_use",
            id: toolUseId,
            name: "get_record",
            input: { id: "MUG-7" }
          }
        ]
      },
      {
        role: "user",
        content: [
          {
            type: "tool_result",
            tool_use_id: toolUseId,
            content: "stock: 140, sales by week: 20, 35, 61, suppliers: SUP-2, SUP-5"
          }
        ]
      }
    ]
  });

  for (const block of response.content) {
    switch (block.type) {
      case "thinking":
        if (block.thinking) {
          console.log(`Thinking: ${block.thinking}`);
        }
        break;
      case "tool_use":
        console.log(`Tool call: ${block.name}`);
        break;
      case "text":
        console.log(block.text);
        break;
    }
  }
  ```

  ```csharp C#
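  using System;
  using System.Collections.Generic;
  using System.Text.Json;
  using Anthropic;
  using Anthropic.Models.Messages;

  AnthropicClient client = new();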

  var toolUseId = "toolu_01D7FLrfh4GYq7yT1ULFeyMV";

  var response = await client.Messages.Create(new MessageCreateParams
  {
      Model = Model.ClaudeOpus5_6,
      MaxTokens = 16000,
      Thinking = new ThinkingConfigAdaptive { Display = Display.Summarized },
      Tools =
      [
          new Tool
          {
              Name = "get_record",
              Description = "Get a product or supplier record by ID.",
              InputSchema = new InputSchema
              {
                  Properties = new Dictionary<string, JsonElement>
                  {
                      ["id"] = JsonSerializer.SerializeToElement(
                          new { type = "string" }
                      ),
                  },
                  Required = ["id"],
              },
          },
      ],
      Messages =
      [
          new UserMessageParam
          {
              Content = "Will product MUG-7 sell out before a reorder lands?",
          },
          // Claude's first response. Send it back whole, with any thinking
          // blocks.
          new AssistantMessageParam
          {
              Content = new List<ContentBlockParam>
              {
                  new ToolUseBlockParam
                  {
                      ID = toolUseId,
                      Name = "get_record",
                      Input = new Dictionary<string, JsonElement>
                      {
                          ["id"] = JsonSerializer.SerializeToElement("MUG-7"),
                      },
                  },
              },
          },
          new UserMessageParam
          {
              Content = new List<ContentBlockParam>
              {
                  new ToolResultBlockParam(toolUseId)
                  {
                      Content = "stock: 140, sales by week: 20, 35, 61, "
                          + "suppliers: SUP-2, SUP-5",
                  },
              },
          },
      ],
  });

  foreach (var block in response.Content)
  {
      if (block.TryPickThinking(out var thinking) && thinking.Thinking != "")
      {
          Console.WriteLine($"Thinking: {thinking.Thinking}");
      }
      else if (block.TryPickToolUse(out var toolUse))
      {
          Console.WriteLine($"Tool call: {toolUse.Name}");
      }
      else if (block.TryPickText(out var text))
      {
          Console.WriteLine(text.Text);
      }
  }
  ```

  ```go Go
  package main

  import (
  	"context"
  	"fmt"
  	"log"

  	"github.com/anthropics/anthropic-sdk-go/v2"
  )

  func main() {
  	client := anthropic.NewClient()

  	question := "Will product MUG-7 sell out before a reorder lands?"
  	toolUseID := "toolu_01D7FLrfh4GYq7yT1ULFeyMV"
  	toolInput := map[string]any{"id": "MUG-7"}
  	toolResult := "stock: 140, sales by week: 20, 35, 61, " +
  		"suppliers: SUP-2, SUP-5"

  	ctx := context.Background()
  	response, err := client.Messages.New(ctx, anthropic.MessageNewParams{
  		Model:     anthropic.ModelClaudeOpus5_6,
  		MaxTokens: 16000,
  		Thinking: anthropic.ThinkingConfigParamUnion{
  			OfAdaptive: &anthropic.ThinkingConfigAdaptiveParam{
  				Display: anthropic.ThinkingConfigAdaptiveDisplaySummarized,
  			},
  		},
  		Tools: []anthropic.ToolUnionParam{{
  			OfTool: &anthropic.ToolParam{
  				Name: "get_record",
  				Description: anthropic.String(
  					"Get a product or supplier record by ID.",
  				),
  				InputSchema: anthropic.ToolInputSchemaParam{
  					Properties: map[string]any{
  						"id": map[string]any{"type": "string"},
  					},
  					Required: []string{"id"},
  				},
  			},
  		}},
  		Messages: []anthropic.MessageParam{
  			anthropic.NewUserMessage(anthropic.NewTextBlock(question)),
  			// Claude's first response. Send it back whole, with any thinking
  			// blocks.
  			anthropic.NewAssistantMessage(
  				anthropic.NewToolUseBlock(toolUseID, toolInput, "get_record"),
  			),
  			anthropic.NewUserMessage(
  				anthropic.NewToolResultBlock(toolUseID, toolResult, false),
  			),
  		},
  	})
  	if err != nil {
  		log.Fatal(err)
  	}

  	for _, block := range response.Content {
  		switch block := block.AsAny().(type) {
  		case anthropic.ThinkingBlock:
  			if block.Thinking != "" {
  				fmt.Println("Thinking:", block.Thinking)
  			}
  		case anthropic.ToolUseBlock:
  			fmt.Println("Tool call:", block.Name)
  		case anthropic.TextBlock:
  			fmt.Println(block.Text)
  		}
  	}
  }
  ```

  ```java Java
  import com.anthropic.client.AnthropicClient;
  import com.anthropic.client.okhttp.AnthropicOkHttpClient;
  import com.anthropic.core.JsonValue;
  import com.anthropic.models.messages.ContentBlockParam;
  import com.anthropic.models.messages.Message;
  import com.anthropic.models.messages.MessageCreateParams;
  import com.anthropic.models.messages.Model;
  import com.anthropic.models.messages.ThinkingConfigAdaptive;
  import com.anthropic.models.messages.Tool;
  import com.anthropic.models.messages.ToolResultBlockParam;
  import com.anthropic.models.messages.ToolUseBlockParam;
  import java.util.List;
  import java.util.Map;

  // Compact source file (Java 25 or later), which also provides IO.println.
  void main() {
      AnthropicClient client = AnthropicOkHttpClient.fromEnv();

      String toolUseId = "toolu_01D7FLrfh4GYq7yT1ULFeyMV";

      MessageCreateParams params = MessageCreateParams.builder()
          .model(Model.CLAUDE_OPUS_5_6)
          .maxTokens(16000L)
          .thinking(ThinkingConfigAdaptive.builder()
              .display(ThinkingConfigAdaptive.Display.SUMMARIZED)
              .build())
          .addTool(Tool.builder()
              .name("get_record")
              .description("Get a product or supplier record by ID.")
              .inputSchema(Tool.InputSchema.builder()
                  .properties(
                      JsonValue.from(Map.of("id", Map.of("type", "string"))))
                  .required(List.of("id"))
                  .build())
              .build())
          .addUserMessage("Will product MUG-7 sell out before a reorder lands?")
          // Claude's first response. Send it back whole, with any thinking
          // blocks.
          .addAssistantMessageOfContentBlockParams(List.of(
              ContentBlockParam.ofToolUse(ToolUseBlockParam.builder()
                  .id(toolUseId)
                  .name("get_record")
                  .input(ToolUseBlockParam.Input.builder()
                      .putAdditionalProperty("id", JsonValue.from("MUG-7"))
                      .build())
                  .build())))
          .addUserMessageOfContentBlockParams(List.of(
              ContentBlockParam.ofToolResult(ToolResultBlockParam.builder()
                  .toolUseId(toolUseId)
                  .content("stock: 140, sales by week: 20, 35, 61, "
                      + "suppliers: SUP-2, SUP-5")
                  .build())))
          .build();

      Message response = client.messages().create(params);

      for (var block : response.content()) {
          block.thinking()
              .filter(thinking -> !thinking.thinking().isEmpty())
              .ifPresent(thinking ->
                  IO.println("Thinking: " + thinking.thinking()));
          block.toolUse().ifPresent(toolUse ->
              IO.println("Tool call: " + toolUse.name()));
          block.text().ifPresent(text -> IO.println(text.text()));
      }
  }
  ```

  ```php PHP
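  <?php

  require __DIR__ . '/vendor/autoload.php';

  use Anthropic\Client;
  use Anthropic\Messages\Model;

  $client = new Client();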

  $toolUseId = 'toolu_01D7FLrfh4GYq7yT1ULFeyMV';

  $response = $client->messages->create(
      model: Model::CLAUDE_OPUS_5_6,
      maxTokens: 16000,
      thinking: ['type' => 'adaptive', 'display' => 'summarized'],
      tools: [[
          'name' => 'get_record',
          'description' => 'Get a product or supplier record by ID.',
          'inputSchema' => [
              'type' => 'object',
              'properties' => ['id' => ['type' => 'string']],
              'required' => ['id'],
          ],
      ]],
      messages: [
          [
              'role' => 'user',
              'content' => 'Will product MUG-7 sell out before a reorder lands?',
          ],
          // Claude's first response. Send it back whole, with any thinking
          // blocks.
          ['role' => 'assistant', 'content' => [[
              'type' => 'tool_use',
              'id' => $toolUseId,
              'name' => 'get_record',
              'input' => ['id' => 'MUG-7'],
          ]]],
          ['role' => 'user', 'content' => [[
              'type' => 'tool_result',
              'toolUseID' => $toolUseId,
              'content' => 'stock: 140, sales by week: 20, 35, 61, '
                  . 'suppliers: SUP-2, SUP-5',
          ]]],
      ],
  );

  foreach ($response->content as $block) {
      switch (true) {
          case $block instanceof \Anthropic\Messages\ThinkingBlock:
              if ($block->thinking !== '') {
                  echo "Thinking: {$block->thinking}\n";
              }
              break;
          case $block instanceof \Anthropic\Messages\ToolUseBlock:
              echo "Tool call: {$block->name}\n";
              break;
          case $block instanceof \Anthropic\Messages\TextBlock:
              echo $block->text, PHP_EOL;
              break;
      }
  }
  ```

  ```ruby Ruby
  require "anthropic"

  client = Anthropic::Client.new

  tool_use_id = "toolu_01D7FLrfh4GYq7yT1ULFeyMV"

  response = client.messages.create(
    model: Anthropic::Model::CLAUDE_OPUS_5_6,
    max_tokens: 16_000,
    thinking: {type: :adaptive, display: :summarized},
    tools: [
      {
        name: "get_record",
        description: "Get a product or supplier record by ID.",
        input_schema: {
          type: "object",
          properties: {id: {type: "string"}},
          required: ["id"]
        }
      }
    ],
    messages: [
      {
        role: "user",
        content: "Will product MUG-7 sell out before a reorder lands?"
      },
      # Claude's first response. Send it back whole, with any thinking blocks.
      {
        role: "assistant",
        content: [
          {
            type: "tool_use",
            id: tool_use_id,
            name: "get_record",
            input: {id: "MUG-7"}
          }
        ]
      },
      {
        role: "user",
        content: [
          {
            type: "tool_result",
            tool_use_id: tool_use_id,
            content: "stock: 140, sales by week: 20, 35, 61, " \
                     "suppliers: SUP-2, SUP-5"
          }
        ]
      }
    ]
  )

  response.content.each do |block|
    case block
    when Anthropic::Models::ThinkingBlock
      puts "Thinking: #{block.thinking}" unless block.thinking.empty?
    when Anthropic::Models::ToolUseBlock
      puts "Tool call: #{block.name}"
    when Anthropic::Models::TextBlock
      puts block.text
    end
  end
  ```

  ```rust Rust
  // cargo add anthropic schemars serde_json --features anthropic/schemars
  // cargo add tokio --features macros,rt-multi-thread
  // ...
  #[derive(JsonSchema)]
  struct GetRecord {
      id: String,
  }

  #[tokio::main]
  async fn main() -> anthropic::Result<()> {
      let client = Client::from_env()?;

      let tool_use_id = "toolu_01D7FLrfh4GYq7yT1ULFeyMV";

      let tool = Tool::for_type::<GetRecord>("get_record")
          .description("Get a product or supplier record by ID.");

      let tool_use = ToolUseBlockParam::builder()
          .id(tool_use_id)
          .name("get_record")
          .input(json!({"id": "MUG-7"}))
          .build();
      let tool_result = ToolResultBlockParam::new(tool_use_id)
          .content("stock: 140, sales by week: 20, 35, 61, suppliers: SUP-2, SUP-5");

      let thinking = ThinkingConfigAdaptive::new().display(ThinkingDisplayMode::Summarized);
      let params = MessageCreateParams::builder()
          .model(Model::ClaudeOpus5_6)
          .max_tokens(16_000)
          .thinking(thinking)
          .add_tool(tool)
          .messages([
              MessageParam::user("Will product MUG-7 sell out before a reorder lands?"),
              // Claude's first response. Send it back whole, with any thinking
              // blocks.
              MessageParam::assistant(vec![tool_use]),
              MessageParam::user(vec![tool_result]),
          ])
          .build();
      let response = client.messages().create(params).await?;

      for block in &response.content {
          match block {
              ContentBlock::Thinking(block) if !block.thinking.is_empty() => {
                  println!("Thinking: {}", block.thinking)
              }
              ContentBlock::ToolUse(block) => {
                  println!("Tool call: {}", block.name)
              }
              ContentBlock::Text(block) => println!("{}", block.text),
              _ => {}
          }
      }
      Ok(())
  }
  ```
</CodeGroup>

When you return the next tool result, send the previous response back whole, including its thinking blocks. See [Thinking with tool use](https://platform.claude.com/docs/en/build-with-claude/thinking/reference/tool-use) for the full rules.
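
A full loop might look like this minimal sketch. So that it runs offline, a scripted stand-in replaces the API call and returns plain dictionaries. The `run_loop` and `scripted_create` names, the record for SUP-2, the IDs, the signatures, and the scripted text are all hypothetical, and the sketch assumes that a response with tool calls has `stop_reason` set to `"tool_use"`.

```python
# Hypothetical data store behind the get_record tool.
RECORDS = {
    "MUG-7": "stock: 140, sales by week: 20, 35, 61, suppliers: SUP-2, SUP-5",
    "SUP-2": "lead time: 2 weeks",
}


def run_loop(create, question, max_requests=10):
    """Hypothetical loop: call the model until it stops asking for tools."""
    messages = [{"role": "user", "content": question}]
    for _ in range(max_requests):
        response = create(messages)
        # Send the response back whole, thinking blocks included.
        messages.append({"role": "assistant", "content": response["content"]})
        if response["stop_reason"] != "tool_use":
            return messages
        # Answer every tool call in this response in one user message.
        results = [
            {
                "type": "tool_result",
                "tool_use_id": block["id"],
                "content": RECORDS.get(block["input"]["id"], "not found"),
            }
            for block in response["content"]
            if block["type"] == "tool_use"
        ]
        messages.append({"role": "user", "content": results})
    raise RuntimeError("The loop hit max_requests before a final answer.")


def thinking(text):
    # The signature here is a placeholder, not a real value.
    return {"type": "thinking", "thinking": text, "signature": "placeholder"}


def call(tool_use_id, record_id):
    return {
        "type": "tool_use",
        "id": tool_use_id,
        "name": "get_record",
        "input": {"id": record_id},
    }


# Hypothetical scripted responses that stand in for the API.
SCRIPT = iter([
    {"stop_reason": "tool_use",
     "content": [thinking("Check stock first."), call("toolu_a", "MUG-7")]},
    {"stop_reason": "tool_use",
     "content": [thinking("Sales are climbing."), call("toolu_b", "SUP-2")]},
    {"stop_reason": "end_turn",
     "content": [thinking("Two weeks need more than 140 units."),
                 {"type": "text", "text": "Likely to sell out in week 2."}]},
])


def scripted_create(messages):
    return next(SCRIPT)


transcript = run_loop(
    scripted_create, "Will product MUG-7 sell out before a reorder lands?"
)
print(transcript[-1]["content"][-1]["text"])  # Likely to sell out in week 2.
```

The loop appends each response's content without filtering it by block type, which keeps the thinking blocks in place. With an SDK, `create` would wrap the Messages API call, and you would read fields as attributes instead of dictionary keys.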

## Ask for more reflection on results

Claude often skips thinking when the next call is obvious. If it moves on from a result too quickly, raise [effort](https://platform.claude.com/docs/en/build-with-claude/effort) or add a line like this one to the system prompt:

```text System wrap
After each tool result, reflect on what it shows and plan your next step before you act.
```
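
One way to apply the line is to append it to your existing system prompt when you build the request, as in this sketch. The `build_request` helper and the base prompt are hypothetical, and the sketch assumes the prompt goes in the top-level `system` field.

```python
REFLECT = (
    "After each tool result, reflect on what it shows and plan your next "
    "step before you act."
)


def build_request(system_prompt, tools, messages):
    """Hypothetical helper: return keyword arguments for a Messages API call."""
    return {
        "model": "claude-opus-5-6",
        "max_tokens": 16000,
        "thinking": {"type": "adaptive", "display": "summarized"},
        # Assumption: the system prompt goes in the top-level system field.
        "system": f"{system_prompt}\n\n{REFLECT}",
        "tools": tools,
        "messages": messages,
    }


# Hypothetical base prompt. The tool list is left empty for brevity.
request = build_request(
    "You are an inventory assistant.",
    tools=[],
    messages=[{"role": "user", "content": "Will product MUG-7 sell out?"}],
)
print(request["system"])
```

Keeping the same system prompt for every request in the loop gives Claude the same instruction after each result.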

## Considerations

* **Cost:** Each round of thinking is billed once as output, and then as input on each later request in the turn. [Thinking pricing](https://platform.claude.com/docs/en/build-with-claude/thinking/pricing) shows how to measure it.
* **Output limit:** `max_tokens` applies to each request, so it doesn't bound the whole loop. A [task budget](https://platform.claude.com/docs/en/build-with-claude/task-budgets) gives Claude a target for the whole turn.
* **Caching:** More thinking blocks sit between tool results, so dropping or clearing one invalidates more of the cache. [Thinking context and caching](https://platform.claude.com/docs/en/build-with-claude/thinking/reference/context-and-caching) lists what each change invalidates.
* **Extended thinking:** With [extended thinking](https://platform.claude.com/docs/en/build-with-claude/extended-thinking), which is deprecated, interleaved thinking needs the `interleaved-thinking-2025-05-14` beta header. [Interleaving by model](https://platform.claude.com/docs/en/build-with-claude/extended-thinking/reference#interleaving-by-model), in the extended thinking reference, lists where it works.
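
The cost and output limit points can be sketched with a rough estimate. The token counts and the `thinking_tokens_billed` helper are hypothetical. The sketch assumes that each round of thinking is resent on every later request in the turn, and it ignores caching.

```python
def thinking_tokens_billed(rounds):
    """Hypothetical estimate: (output, input) thinking tokens for one turn."""
    output_tokens = sum(rounds)
    last = len(rounds) - 1
    # Assumption: thinking from request i is resent as input on each of the
    # (last - i) later requests, with no caching.
    input_tokens = sum(
        tokens * (last - i) for i, tokens in enumerate(rounds)
    )
    return output_tokens, input_tokens


# Hypothetical thinking tokens for a turn with three requests.
rounds = [800, 500, 300]
print(thinking_tokens_billed(rounds))  # (1600, 2100)

# max_tokens caps each request, so the loop's ceiling grows with its length.
max_tokens = 16000
loop_ceiling = max_tokens * len(rounds)
print(loop_ceiling)  # 48000
```

Under these assumptions, early rounds of thinking cost the most as input, because they're resent the most times.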

## Examples

<CardGroup cols={2}>
  <Card title="Build an agent that thinks across tool calls" icon="graduation-cap" href="https://platform.claude.com/docs/en/build-with-claude/thinking/examples/think-with-tools-across-turns">
    Build a small inventory agent that reasons between tool calls and keeps its reasoning from one turn to the next.
  </Card>
</CardGroup>

## Availability

Interleaved thinking is available or in beta on select models, depending on the model and platform. It's eligible for zero data retention and HIPAA readiness.

### API support

* **[Messages API](https://platform.claude.com/docs/en/build-with-claude/working-with-messages)**: On by default. Part of adaptive thinking.
* **[Managed Agents](https://platform.claude.com/docs/en/managed-agents/overview)**: Always on. Part of adaptive thinking, which Managed Agents sets.

#### Claude API

| API | Status | Models |
| ----- | ----- | ----- |
| [Messages API](https://platform.claude.com/docs/en/build-with-claude/working-with-messages) | Available | [Claude Fable 5.2](https://platform.claude.com/docs/en/models/fable-5-2/overview), [Claude Mythos 5.2](https://platform.claude.com/docs/en/models/mythos-5-2/overview), [Claude Fable 5.1](https://platform.claude.com/docs/en/models/fable-5-1/overview), [Claude Mythos 5.1](https://platform.claude.com/docs/en/models/mythos-5-1/overview), [Claude Fable 5](https://platform.claude.com/docs/en/models/fable-5/overview), [Claude Mythos 5](https://platform.claude.com/docs/en/models/mythos-5/overview), Claude Mythos Preview, [Claude Opus 5.6](https://platform.claude.com/docs/en/models/opus-5-6/overview), [Claude Opus 5.5](https://platform.claude.com/docs/en/models/opus-5-5/overview), [Claude Opus 5](https://platform.claude.com/docs/en/models/opus-5/overview), [Claude Opus 4.8](https://platform.claude.com/docs/en/models/opus-4-8/overview), [Claude Opus 4.7](https://platform.claude.com/docs/en/models/opus-4-7/overview), [Claude Opus 4.6](https://platform.claude.com/docs/en/models/opus-4-6/overview), [Claude Sonnet 5.6](https://platform.claude.com/docs/en/models/sonnet-5-6/overview), [Claude Sonnet 5.5](https://platform.claude.com/docs/en/models/sonnet-5-5/overview), [Claude Sonnet 5](https://platform.claude.com/docs/en/models/sonnet-5/overview), [Claude Sonnet 4.6](https://platform.claude.com/docs/en/models/sonnet-4-6/overview), [Claude Haiku 5.5](https://platform.claude.com/docs/en/models/haiku-5-5/overview) |
| [Messages API](https://platform.claude.com/docs/en/build-with-claude/working-with-messages) | Beta<sup>1</sup> | [Claude Opus 4.5](https://platform.claude.com/docs/en/models/opus-4-5/overview), [Claude Haiku 4.5](https://platform.claude.com/docs/en/models/haiku-4-5/overview) |
| [Managed Agents](https://platform.claude.com/docs/en/managed-agents/overview) | Available | Claude Fable 5.2, Claude Mythos 5.2, Claude Fable 5.1, Claude Mythos 5.1, Claude Fable 5, Claude Mythos 5, Claude Mythos Preview, Claude Opus 5.6, Claude Opus 5.5, Claude Opus 5, Claude Opus 4.8, Claude Opus 4.7, Claude Opus 4.6, Claude Sonnet 5.6, Claude Sonnet 5.5, Claude Sonnet 5, Claude Sonnet 4.6, Claude Haiku 5.5 |

1. Claude Opus 4.5 and Claude Haiku 4.5 interleave only with the deprecated extended thinking and the beta. See [Interleaving by model](https://platform.claude.com/docs/en/build-with-claude/extended-thinking/reference#interleaving-by-model).

#### [Amazon Bedrock](https://platform.claude.com/docs/en/build-with-claude/claude-in-amazon-bedrock)

| API | Status | Models |
| ----- | ----- | ----- |
| [Messages API](https://platform.claude.com/docs/en/build-with-claude/working-with-messages) | Available | Claude Fable 5.1, Claude Mythos 5.1, Claude Fable 5, Claude Mythos 5, Claude Opus 5.5, Claude Opus 5, Claude Opus 4.8, Claude Opus 4.7, Claude Sonnet 5.5, Claude Sonnet 5, Claude Haiku 5.5 |
| [Messages API](https://platform.claude.com/docs/en/build-with-claude/working-with-messages) | Beta<sup>1</sup> | Claude Haiku 4.5 |

1. Claude Opus 4.5 and Claude Haiku 4.5 interleave only with the deprecated extended thinking and the beta. See [Interleaving by model](https://platform.claude.com/docs/en/build-with-claude/extended-thinking/reference#interleaving-by-model).

#### [Amazon Bedrock (bedrock-runtime)](https://platform.claude.com/docs/en/build-with-claude/claude-on-amazon-bedrock-legacy)

| API | Status | Models |
| ----- | ----- | ----- |
| [Messages API](https://platform.claude.com/docs/en/build-with-claude/working-with-messages) | Available | Claude Fable 5.2, Claude Mythos 5.2, Claude Fable 5.1, Claude Mythos 5.1, Claude Fable 5, Claude Opus 5.6, Claude Opus 5.5, Claude Opus 5, Claude Opus 4.8, Claude Opus 4.7, Claude Opus 4.6, Claude Sonnet 5.6, Claude Sonnet 5.5, Claude Sonnet 5, Claude Sonnet 4.6, Claude Haiku 5.5 |
| [Messages API](https://platform.claude.com/docs/en/build-with-claude/working-with-messages) | Beta<sup>1</sup> | Claude Opus 4.5, Claude Haiku 4.5 |

1. Claude Opus 4.5 and Claude Haiku 4.5 interleave only with the deprecated extended thinking and the beta. See [Interleaving by model](https://platform.claude.com/docs/en/build-with-claude/extended-thinking/reference#interleaving-by-model).

#### [Claude Platform on AWS](https://platform.claude.com/docs/en/build-with-claude/claude-platform-on-aws)

| API | Status | Models |
| ----- | ----- | ----- |
| [Messages API](https://platform.claude.com/docs/en/build-with-claude/working-with-messages) | Available | Claude Fable 5.2, Claude Fable 5.1, Claude Fable 5, Claude Opus 5.6, Claude Opus 5.5, Claude Opus 5, Claude Opus 4.8, Claude Opus 4.7, Claude Opus 4.6, Claude Sonnet 5.6, Claude Sonnet 5.5, Claude Sonnet 5, Claude Sonnet 4.6, Claude Haiku 5.5 |
| [Messages API](https://platform.claude.com/docs/en/build-with-claude/working-with-messages) | Beta<sup>1</sup> | Claude Opus 4.5, Claude Haiku 4.5 |
| [Managed Agents](https://platform.claude.com/docs/en/managed-agents/overview) | Available | Claude Fable 5.2, Claude Fable 5.1, Claude Fable 5, Claude Opus 5.6, Claude Opus 5.5, Claude Opus 5, Claude Opus 4.8, Claude Opus 4.7, Claude Opus 4.6, Claude Sonnet 5.6, Claude Sonnet 5.5, Claude Sonnet 5, Claude Sonnet 4.6, Claude Haiku 5.5 |

1. Claude Opus 4.5 and Claude Haiku 4.5 interleave only with the deprecated extended thinking and the beta. See [Interleaving by model](https://platform.claude.com/docs/en/build-with-claude/extended-thinking/reference#interleaving-by-model).

#### [Claude Models on Google Cloud (Anthropic managed)](https://platform.claude.com/docs/en/build-with-claude/claude-models-on-google-cloud/anthropic-managed)

| API | Status | Models |
| ----- | ----- | ----- |
| [Messages API](https://platform.claude.com/docs/en/build-with-claude/working-with-messages) | Available | Claude Fable 5.2, Claude Mythos 5.2, Claude Fable 5.1, Claude Mythos 5.1, Claude Fable 5, Claude Mythos 5, Claude Opus 5.6, Claude Opus 5.5, Claude Opus 5, Claude Opus 4.8, Claude Opus 4.7, Claude Opus 4.6, Claude Sonnet 5.6, Claude Sonnet 5.5, Claude Sonnet 5, Claude Sonnet 4.6, Claude Haiku 5.5 |
| [Messages API](https://platform.claude.com/docs/en/build-with-claude/working-with-messages) | Beta<sup>1</sup> | Claude Opus 4.5, Claude Haiku 4.5 |
| [Managed Agents](https://platform.claude.com/docs/en/managed-agents/overview) | Available | Claude Fable 5.2, Claude Mythos 5.2, Claude Fable 5.1, Claude Mythos 5.1, Claude Fable 5, Claude Mythos 5, Claude Opus 5.6, Claude Opus 5.5, Claude Opus 5, Claude Opus 4.8, Claude Opus 4.7, Claude Opus 4.6, Claude Sonnet 5.6, Claude Sonnet 5.5, Claude Sonnet 5, Claude Sonnet 4.6, Claude Haiku 5.5 |

1. Claude Opus 4.5 and Claude Haiku 4.5 interleave only with the deprecated extended thinking and the beta. See [Interleaving by model](https://platform.claude.com/docs/en/build-with-claude/extended-thinking/reference#interleaving-by-model).

#### [Claude Models on Google Cloud (Google managed)](https://platform.claude.com/docs/en/build-with-claude/claude-models-on-google-cloud/google-managed), [Microsoft Foundry (hosted on Anthropic)](https://platform.claude.com/docs/en/build-with-claude/claude-in-microsoft-foundry)

| API | Status | Models |
| ----- | ----- | ----- |
| [Messages API](https://platform.claude.com/docs/en/build-with-claude/working-with-messages) | Available | Claude Fable 5.2, Claude Mythos 5.2, Claude Fable 5.1, Claude Mythos 5.1, Claude Fable 5, Claude Mythos 5, Claude Opus 5.6, Claude Opus 5.5, Claude Opus 5, Claude Opus 4.8, Claude Opus 4.7, Claude Opus 4.6, Claude Sonnet 5.6, Claude Sonnet 5.5, Claude Sonnet 5, Claude Sonnet 4.6, Claude Haiku 5.5 |
| [Messages API](https://platform.claude.com/docs/en/build-with-claude/working-with-messages) | Beta<sup>1</sup> | Claude Opus 4.5, Claude Haiku 4.5 |

1. Claude Opus 4.5 and Claude Haiku 4.5 interleave only with the deprecated extended thinking and the beta. See [Interleaving by model](https://platform.claude.com/docs/en/build-with-claude/extended-thinking/reference#interleaving-by-model).

#### [Microsoft Foundry (hosted on Azure)](https://platform.claude.com/docs/en/build-with-claude/claude-in-microsoft-foundry)

| API | Status | Models |
| ----- | ----- | ----- |
| [Messages API](https://platform.claude.com/docs/en/build-with-claude/working-with-messages) | Available | Claude Opus 5.5, Claude Opus 5, Claude Opus 4.8, Claude Sonnet 5.6, Claude Sonnet 5.5, Claude Sonnet 5, Claude Haiku 5.5 |
| [Messages API](https://platform.claude.com/docs/en/build-with-claude/working-with-messages) | Beta<sup>1</sup> | Claude Haiku 4.5 |

1. Claude Opus 4.5 and Claude Haiku 4.5 interleave only with the deprecated extended thinking and the beta. See [Interleaving by model](https://platform.claude.com/docs/en/build-with-claude/extended-thinking/reference#interleaving-by-model).

### Required beta headers

[Beta headers overview](https://platform.claude.com/docs/en/api/beta-headers)

Beta headers let you use experimental features and new model capabilities before they become part of the standard API.

| Header | APIs | Models |
| ----- | ----- | ----- |
| `interleaved-thinking-2025-05-14` | [Messages API](https://platform.claude.com/docs/en/build-with-claude/working-with-messages) | Claude Haiku 4.5, Claude Opus 4.5 |
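
If your code supports several models, it can choose the thinking settings by model, as in this minimal sketch. The model IDs and the beta name come from this page. The `interleaving_options` helper and the budget of 10,000 tokens are hypothetical, and the sketch assumes the `anthropic-beta` header and the `"enabled"` extended thinking format. Other platforms may pass betas differently.

```python
INTERLEAVED_BETA = "interleaved-thinking-2025-05-14"

# Models that interleave only with extended thinking and the beta.
BETA_MODELS = {"claude-opus-4-5-20251101", "claude-haiku-4-5-20251001"}


def interleaving_options(model, budget_tokens=10000):
    """Hypothetical helper: return (thinking config, extra HTTP headers)."""
    if model in BETA_MODELS:
        # Assumption: extended thinking uses type "enabled" with a budget,
        # and the beta name goes in the anthropic-beta header.
        thinking = {"type": "enabled", "budget_tokens": budget_tokens}
        return thinking, {"anthropic-beta": INTERLEAVED_BETA}
    # Adaptive thinking interleaves by default, with no beta header.
    return {"type": "adaptive", "display": "summarized"}, {}


print(interleaving_options("claude-haiku-4-5-20251001"))
print(interleaving_options("claude-opus-5-6"))
```

The helper treats every other model as one that supports adaptive thinking, so check the model against the platform tables first.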

### Data handling

[Data handling overview](https://platform.claude.com/docs/en/manage-claude/api-and-data-retention#feature-eligibility)

| Item | Zero data retention | HIPAA |
| ----- | ----- | ----- |
| Status | Eligible (restrictions apply to [Covered Models](https://platform.claude.com/docs/en/manage-claude/api-and-data-retention#model-specific-data-retention-requirements)) | Eligible |

Applicable endpoints:

* `/v1/messages`