---
title: Progress updates
url: https://platform.claude.com/docs/en/build-with-claude/thinking/progress-updates
description: Show the short notes that Claude writes between tool calls, and keep its reasoning hidden.
featureMetadata:
  status: beta
  betaHeader: thinking-display-updates-2026-08-18
  zdr:
    eligibility: eligible
    note: Restrictions apply to [Covered Models](https://platform.claude.com/docs/en/manage-claude/api-and-data-retention#model-specific-data-retention-requirements).
  supportedModels:
    - claude-fable-5-2
    - claude-mythos-5-2
    - claude-fable-5-1
    - claude-mythos-5-1
    - claude-fable-5
    - claude-opus-5-6
    - claude-opus-5-5
    - claude-sonnet-5-6
    - claude-sonnet-5-5
  supportedPlatforms:
    Claude API: beta
    Amazon Bedrock: beta
    Amazon Bedrock (bedrock-runtime):
      availability: beta
      note: Send the beta in the `anthropic_beta` array of the request body.
    Claude Platform on AWS: beta
    Claude Models on Google Cloud (Anthropic managed): beta
    Claude Models on Google Cloud (Google managed): beta
    Microsoft Foundry: beta
---

> **The display setting for progress updates is in beta:** Send the `thinking-display-updates-2026-08-18` beta with each request.

**API support**: Usage differs by product.

* **Messages API**: Set `thinking.display` to `"updates"`.
* **Managed Agents**: Not available. An agent has no `thinking` field, so it has no display setting.

Progress updates are short notes that Claude writes between tool calls about what it found and what it will do next. They’re written for the person watching the agent, and they’re separate from Claude’s reasoning. Show them as a status line so that a long task doesn’t look stalled.

## When to use progress updates

Use progress updates when you:

* Have an agent interface that goes quiet during long runs of tool calls
* Want a status line for each step, with no reasoning on screen
* Switched models, and the notes between tool calls stopped showing as text

Other features fit related needs better:

* To show the reasoning too, [show a summary of the thinking](https://platform.claude.com/docs/en/build-with-claude/thinking#show-a-summary-of-the-thinking).
* To show a status line while Claude thinks, use [thinking titles](https://platform.claude.com/docs/en/build-with-claude/thinking/titles).
* To give people exact text partway through a task, such as code, give Claude a [custom tool](https://platform.claude.com/docs/en/agents-and-tools/tool-use/define-tools) that sends a message.
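
The text of a progress update is a summary, so a custom tool is a better channel for exact text. This is a minimal sketch of such a tool, working on blocks as plain JSON dictionaries. The tool name `send_message`, its `text` field, the `handle_send_message` helper, and the sample call are hypothetical.

```python
from typing import Any, Callable

# Hypothetical tool: the name and schema are your app's choice.
SEND_MESSAGE_TOOL = {
    "name": "send_message",
    "description": "Show exact text, such as code, to the user right away.",
    "input_schema": {
        "type": "object",
        "properties": {"text": {"type": "string"}},
        "required": ["text"],
    },
}


def handle_send_message(
    block: dict[str, Any], show: Callable[[str], None]
) -> dict[str, Any]:
    """Hypothetical helper: display the text unchanged and build the tool result."""
    show(block["input"]["text"])
    return {
        "type": "tool_result",
        "tool_use_id": block["id"],
        "content": "Shown to the user.",
    }


# Hypothetical tool call, as it might appear in a response.
call = {
    "type": "tool_use",
    "id": "toolu_example",
    "name": "send_message",
    "input": {"text": "retry(refresh=True)"},
}
shown: list[str] = []
result = handle_send_message(call, shown.append)
print(shown)  # ['retry(refresh=True)']
```

Add the tool definition to `tools`, and send `result` back like any other tool result.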

The display setting for progress updates is available only on the Messages API. With Managed Agents, follow an agent’s progress with [session events](https://platform.claude.com/docs/en/managed-agents/events-and-streaming).

## What progress updates do

A progress update comes back as its own thinking block, right before the tool call that it introduces. By default, that block is empty, so an app that shows only text blocks looks silent. Setting `thinking.display` to `"updates"` fills in the update blocks and leaves the reasoning blocks empty.

![Conversation: between two tool calls, Claude writes a progress update that the app shows as a status line](https://platform.claude.com/docs/images/progress-updates-conversation.svg)

A conversation with two tool calls. The user asks why logins fail after an hour. Claude calls `read_file` on `auth.py`, your app runs it, and the result says that tokens last 3,600 seconds. Claude then writes a progress update, which the app shows as a status line: tokens in `auth.py` last an hour, and Claude is checking whether `session.py` refreshes them. Claude calls `read_file` on `session.py`, and the result shows no refresh call. Claude answers that the retry path never refreshes the expired token.
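
This sketch shows what the display setting changes for the second step of that conversation. It assumes one reasoning block followed by one progress update. The blocks are hand-written and trimmed to the fields the code reads, and the update wording and the `visible_lines` helper are hypothetical.

```python
from typing import Any


def visible_lines(content: list[dict[str, Any]]) -> list[str]:
    """Hypothetical helper: collect text blocks and non-empty thinking blocks."""
    lines = []
    for block in content:
        if block["type"] == "text":
            lines.append(block["text"])
        elif block["type"] == "thinking" and block["thinking"]:
            lines.append(f"Update: {block['thinking']}")
    return lines


# Illustrative blocks, trimmed to the fields used here.
tool_call = {
    "type": "tool_use",
    "name": "read_file",
    "input": {"path": "session.py"},
}

default_content = [
    {"type": "thinking", "thinking": ""},  # reasoning
    {"type": "thinking", "thinking": ""},  # progress update, empty by default
    tool_call,
]
updates_content = [
    {"type": "thinking", "thinking": ""},  # reasoning stays empty
    {"type": "thinking", "thinking": "Checking session.py."},  # update has text
    tool_call,
]

print(visible_lines(default_content))  # []
print(visible_lines(updates_content))  # ['Update: Checking session.py.']
```

Because the reasoning blocks stay empty, the app doesn’t need to tell the two kinds of thinking block apart. It only checks for text.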

Progress updates are available on models including Claude Fable 5.2 and Claude Opus 5.6. See [Availability](https://platform.claude.com/docs/en/build-with-claude/thinking/progress-updates#feature-availability) for all supported models.

## Show progress updates

Set `thinking.display` to `"updates"`, send the beta, and show every thinking block that has text. This request sends a tool result back to Claude, and its system prompt asks for a note before each tool call.

<CodeGroup>
  ```bash cURL wrap
  # The token comes from ant auth login. A workload or key holder sends its own credential.
  curl https://api.anthropic.com/v1/messages \
    -H "Authorization: Bearer $(ant auth print-credentials --access-token)" \
    -H "anthropic-version: 2026-10-21" \
    -H "anthropic-beta: thinking-display-updates-2026-08-18" \
    -H "content-type: application/json" \
    -d '{
      "model": "claude-opus-5-5",
      "max_tokens": 16000,
      "thinking": {"type": "adaptive", "display": "updates"},
      "system": "Before each tool call, say what you found and what comes next.",
      "tools": [{
        "name": "read_file",
        "description": "Read a file in the repository.",
        "input_schema": {
          "type": "object",
          "properties": {"path": {"type": "string"}},
          "required": ["path"]
        }
      }],
      "messages": [
        {"role": "user", "content": "Logins fail after an hour. Find out why."},
        {"role": "assistant", "content": [{
          "type": "tool_use",
          "id": "toolu_01D7FLrfh4GYq7yT1ULFeyMV",
          "name": "read_file",
          "input": {"path": "auth.py"}
        }]},
        {"role": "user", "content": [{
          "type": "tool_result",
          "tool_use_id": "toolu_01D7FLrfh4GYq7yT1ULFeyMV",
          "content": "from session import retry  # tokens last 3600s"
        }]}
      ]
    }'
  ```

  ```bash CLI
  ant beta:messages create \
    --beta thinking-display-updates-2026-08-18 <<'YAML'
  model: claude-opus-5-5
  max_tokens: 16000
  thinking:
    type: adaptive
    display: updates
  system: Before each tool call, say what you found and what comes next.
  tools:
    - name: read_file
      description: Read a file in the repository.
      input_schema:
        type: object
        properties:
          path: {type: string}
        required: [path]
  messages:
    - role: user
      content: Logins fail after an hour. Find out why.
    - role: assistant
      content:
        - type: tool_use
          id: toolu_01D7FLrfh4GYq7yT1ULFeyMV
          name: read_file
          input: {path: auth.py}
    - role: user
      content:
        - type: tool_result
          tool_use_id: toolu_01D7FLrfh4GYq7yT1ULFeyMV
          content: "from session import retry  # tokens last 3600s"
  YAML
  ```

  ```python Python
  import anthropic

  client = anthropic.Anthropic()

  tool_use_id = "toolu_01D7FLrfh4GYq7yT1ULFeyMV"

  response = client.beta.messages.create(
      model="claude-opus-5-5",
      max_tokens=16000,
      thinking={"type": "adaptive", "display": "updates"},
      betas=["thinking-display-updates-2026-08-18"],
      system="Before each tool call, say what you found and what comes next.",
      tools=[
          {
              "name": "read_file",
              "description": "Read a file in the repository.",
              "input_schema": {
                  "type": "object",
                  "properties": {"path": {"type": "string"}},
                  "required": ["path"],
              },
          }
      ],
      messages=[
          {
              "role": "user",
              "content": "Logins fail after an hour. Find out why.",
          },
          # Claude's first response. Send it back whole, with
          # any thinking blocks.
          {
              "role": "assistant",
              "content": [
                  {
                      "type": "tool_use",
                      "id": tool_use_id,
                      "name": "read_file",
                      "input": {"path": "auth.py"},
                  }
              ],
          },
          {
              "role": "user",
              "content": [
                  {
                      "type": "tool_result",
                      "tool_use_id": tool_use_id,
                      "content": ("from session import retry  # tokens last 3600s"),
                  }
              ],
          },
      ],
  )

  for block in response.content:
      match block.type:
          case "thinking" if block.thinking:
              print(f"Update: {block.thinking}")
          case "tool_use":
              print(f"Tool call: {block.name}")
          case "text":
              print(block.text)
  ```

  ```typescript TypeScript
  import Anthropic from "@anthropic-ai/sdk";

  const client = new Anthropic();

  const toolUseId = "toolu_01D7FLrfh4GYq7yT1ULFeyMV";

  const response = await client.beta.messages.create({
    model: "claude-opus-5-5",
    max_tokens: 16000,
    thinking: { type: "adaptive", display: "updates" },
    betas: ["thinking-display-updates-2026-08-18"],
    system: "Before each tool call, say what you found and what comes next.",
    tools: [
      {
        name: "read_file",
        description: "Read a file in the repository.",
        input_schema: {
          type: "object",
          properties: { path: { type: "string" } },
          required: ["path"]
        }
      }
    ],
    messages: [
      { role: "user", content: "Logins fail after an hour. Find out why." },
      // Claude's first response. Send it back whole, with any thinking blocks.
      {
        role: "assistant",
        content: [
          {
            type: "tool_use",
            id: toolUseId,
            name: "read_file",
            input: { path: "auth.py" }
          }
        ]
      },
      {
        role: "user",
        content: [
          {
            type: "tool_result",
            tool_use_id: toolUseId,
            content: "from session import retry  # tokens last 3600s"
          }
        ]
      }
    ]
  });

  for (const block of response.content) {
    switch (block.type) {
      case "thinking":
        if (block.thinking) {
          console.log(`Update: ${block.thinking}`);
        }
        break;
      case "tool_use":
        console.log(`Tool call: ${block.name}`);
        break;
      case "text":
        console.log(block.text);
        break;
    }
  }
  ```

  ```csharp C#
  AnthropicClient client = new();

  var toolUseId = "toolu_01D7FLrfh4GYq7yT1ULFeyMV";

  var response = await client.Beta.Messages.Create(new MessageCreateParams
  {
      Model = Model.ClaudeOpus5_5,
      MaxTokens = 16000,
      Thinking = new BetaThinkingConfigAdaptive { Display = Display.Updates },
      Betas = [AnthropicBeta.ThinkingDisplayUpdates2026_08_18],
      System = "Before each tool call, say what you found and what comes next.",
      Tools =
      [
          new BetaTool
          {
              Name = "read_file",
              Description = "Read a file in the repository.",
              InputSchema = new InputSchema
              {
                  Properties = new Dictionary<string, JsonElement>
                  {
                      ["path"] = JsonSerializer.SerializeToElement(
                          new { type = "string" }),
                  },
                  Required = ["path"],
              },
          },
      ],
      Messages =
      [
          new BetaUserMessageParam
          {
              Content = "Logins fail after an hour. Find out why.",
          },
          // Claude's first response. Send it back whole, with
          // any thinking blocks.
          new BetaAssistantMessageParam
          {
              Content = new List<BetaContentBlockParam>
              {
                  new BetaToolUseBlockParam
                  {
                      ID = toolUseId,
                      Name = "read_file",
                      Input = new Dictionary<string, JsonElement>
                      {
                          ["path"] =
                              JsonSerializer.SerializeToElement("auth.py"),
                      },
                  },
              },
          },
          new BetaUserMessageParam
          {
              Content = new List<BetaContentBlockParam>
              {
                  new BetaToolResultBlockParam(toolUseId)
                  {
                      Content = "from session import retry  # tokens last 3600s",
                  },
              },
          },
      ],
  });

  foreach (var block in response.Content)
  {
      if (block.TryPickThinking(out var thinking) && thinking.Thinking != "")
      {
          Console.WriteLine($"Update: {thinking.Thinking}");
      }
      else if (block.TryPickToolUse(out var toolUse))
      {
          Console.WriteLine($"Tool call: {toolUse.Name}");
      }
      else if (block.TryPickText(out var text))
      {
          Console.WriteLine(text.Text);
      }
  }
  ```

  ```go Go
  client := anthropic.NewClient()

  question := "Logins fail after an hour. Find out why."
  toolUseID := "toolu_01D7FLrfh4GYq7yT1ULFeyMV"
  toolInput := map[string]any{"path": "auth.py"}
  toolResult := "from session import retry  # tokens last 3600s"

  params := anthropic.BetaMessageNewParams{
  	Model:     anthropic.ModelClaudeOpus5_5,
  	MaxTokens: 16000,
  	Thinking: anthropic.BetaThinkingConfigParamUnion{
  		OfAdaptive: &anthropic.BetaThinkingConfigAdaptiveParam{
  			Display: anthropic.BetaThinkingConfigAdaptiveDisplayUpdates,
  		},
  	},
  	Betas: []anthropic.AnthropicBeta{
  		anthropic.AnthropicBetaThinkingDisplayUpdates2026_08_18,
  	},
  	System: []anthropic.BetaTextBlockParam{{
  		Text: "Before each tool call, say what you found " +
  			"and what comes next.",
  	}},
  	Tools: []anthropic.BetaToolUnionParam{{
  		OfTool: &anthropic.BetaToolParam{
  			Name: "read_file",
  			Description: anthropic.String(
  				"Read a file in the repository.",
  			),
  			InputSchema: anthropic.BetaToolInputSchemaParam{
  				Properties: map[string]any{
  					"path": map[string]any{"type": "string"},
  				},
  				Required: []string{"path"},
  			},
  		},
  	}},
  	Messages: []anthropic.BetaMessageParam{
  		anthropic.NewBetaUserMessage(anthropic.NewBetaTextBlock(question)),
  		// Claude's first response. Send it back whole, with
  		// any thinking blocks.
  		{OfAssistant: &anthropic.BetaAssistantMessageParam{
  			Content: []anthropic.BetaContentBlockParamUnion{
  				anthropic.NewBetaToolUseBlock(
  					toolUseID, toolInput, "read_file",
  				),
  			},
  		}},
  		anthropic.NewBetaUserMessage(
  			anthropic.NewBetaToolResultBlock(toolUseID, toolResult, false),
  		),
  	},
  }
  response, err := client.Beta.Messages.New(context.Background(), params)
  if err != nil {
  	log.Fatal(err)
  }

  for _, block := range response.Content {
  	switch block := block.AsAny().(type) {
  	case anthropic.BetaThinkingBlock:
  		if block.Thinking != "" {
  			fmt.Println("Update:", block.Thinking)
  		}
  	case anthropic.BetaToolUseBlock:
  		fmt.Println("Tool call:", block.Name)
  	case anthropic.BetaTextBlock:
  		fmt.Println(block.Text)
  	}
  }
  ```

  ```java Java
  AnthropicClient client = AnthropicOkHttpClient.fromEnv();

  String toolUseId = "toolu_01D7FLrfh4GYq7yT1ULFeyMV";

  MessageCreateParams params = MessageCreateParams.builder()
      .model(Model.CLAUDE_OPUS_5_5)
      .maxTokens(16000L)
      .thinking(BetaThinkingConfigAdaptive.builder()
          .display(BetaThinkingConfigAdaptive.Display.UPDATES)
          .build())
      .addBeta(AnthropicBeta.THINKING_DISPLAY_UPDATES_2026_08_18)
      .system(
          "Before each tool call, say what you found and what comes next.")
      .addTool(BetaTool.builder()
          .name("read_file")
          .description("Read a file in the repository.")
          .inputSchema(BetaTool.InputSchema.builder()
              .properties(
                  JsonValue.from(Map.of("path", Map.of("type", "string"))))
              .required(List.of("path"))
              .build())
          .build())
      .addUserMessage("Logins fail after an hour. Find out why.")
      // Claude's first response. Send it back whole, with
      // any thinking blocks.
      .addAssistantMessageOfContentBlockParams(List.of(
          BetaContentBlockParam.ofToolUse(BetaToolUseBlockParam.builder()
              .id(toolUseId)
              .name("read_file")
              .input(BetaToolUseBlockParam.Input.builder()
                  .putAdditionalProperty("path", JsonValue.from("auth.py"))
                  .build())
              .build())))
      .addUserMessageOfContentBlockParams(List.of(
          BetaContentBlockParam.ofToolResult(
              BetaToolResultBlockParam.builder()
                  .toolUseId(toolUseId)
                  .content("from session import retry  # tokens last 3600s")
                  .build())))
      .build();

  BetaMessage response = client.beta().messages().create(params);

  for (var block : response.content()) {
      block.thinking()
          .filter(thinking -> !thinking.thinking().isEmpty())
          .ifPresent(
              thinking -> IO.println("Update: " + thinking.thinking()));
      block.toolUse().ifPresent(
          toolUse -> IO.println("Tool call: " + toolUse.name()));
      block.text().ifPresent(text -> IO.println(text.text()));
  }
  ```

  ```php PHP
  use Anthropic\Beta\AnthropicBeta;
  use Anthropic\Client;
  use Anthropic\Messages\Model;

  $client = new Client();

  $toolUseId = 'toolu_01D7FLrfh4GYq7yT1ULFeyMV';

  $response = $client->beta->messages->create(
      model: Model::CLAUDE_OPUS_5_5,
      maxTokens: 16000,
      thinking: ['type' => 'adaptive', 'display' => 'updates'],
      betas: [AnthropicBeta::THINKING_DISPLAY_UPDATES_2026_08_18],
      system: 'Before each tool call, say what you found and what comes next.',
      tools: [[
          'name' => 'read_file',
          'description' => 'Read a file in the repository.',
          'inputSchema' => [
              'type' => 'object',
              'properties' => ['path' => ['type' => 'string']],
              'required' => ['path'],
          ],
      ]],
      messages: [
          [
              'role' => 'user',
              'content' => 'Logins fail after an hour. Find out why.',
          ],
          // Claude's first response. Send it back whole, with
          // any thinking blocks.
          ['role' => 'assistant', 'content' => [[
              'type' => 'tool_use',
              'id' => $toolUseId,
              'name' => 'read_file',
              'input' => ['path' => 'auth.py'],
          ]]],
          ['role' => 'user', 'content' => [[
              'type' => 'tool_result',
              'toolUseID' => $toolUseId,
              'content' => 'from session import retry  # tokens last 3600s',
          ]]],
      ],
  );

  foreach ($response->content as $block) {
      switch (true) {
          case $block instanceof \Anthropic\Beta\Messages\BetaThinkingBlock:
              if ($block->thinking !== '') {
                  echo "Update: {$block->thinking}\n";
              }
              break;
          case $block instanceof \Anthropic\Beta\Messages\BetaToolUseBlock:
              echo "Tool call: {$block->name}\n";
              break;
          case $block instanceof \Anthropic\Beta\Messages\BetaTextBlock:
              echo $block->text, PHP_EOL;
              break;
      }
  }
  ```

  ```ruby Ruby
  require "anthropic"

  client = Anthropic::Client.new

  tool_use_id = "toolu_01D7FLrfh4GYq7yT1ULFeyMV"

  response = client.beta.messages.create(
    model: Anthropic::Model::CLAUDE_OPUS_5_5,
    max_tokens: 16_000,
    thinking: {type: :adaptive, display: :updates},
    betas: [Anthropic::AnthropicBeta::THINKING_DISPLAY_UPDATES_2026_08_18],
    system_: "Before each tool call, say what you found and what comes next.",
    tools: [
      {
        name: "read_file",
        description: "Read a file in the repository.",
        input_schema: {
          type: "object",
          properties: {path: {type: "string"}},
          required: ["path"]
        }
      }
    ],
    messages: [
      {role: "user", content: "Logins fail after an hour. Find out why."},
      # Claude's first response. Send it back whole, with any thinking blocks.
      {
        role: "assistant",
        content: [
          {
            type: "tool_use",
            id: tool_use_id,
            name: "read_file",
            input: {path: "auth.py"}
          }
        ]
      },
      {
        role: "user",
        content: [
          {
            type: "tool_result",
            tool_use_id: tool_use_id,
            content: "from session import retry  # tokens last 3600s"
          }
        ]
      }
    ]
  )

  response.content.each do |block|
    case block
    when Anthropic::Models::Beta::BetaThinkingBlock
      puts "Update: #{block.thinking}" unless block.thinking.empty?
    when Anthropic::Models::Beta::BetaToolUseBlock
      puts "Tool call: #{block.name}"
    when Anthropic::Models::Beta::BetaTextBlock
      puts block.text
    end
  end
  ```

  ```rust Rust
  // cargo add anthropic schemars serde_json --features anthropic/schemars
  // ...
  #[derive(JsonSchema)]
  struct ReadFile {
      path: String,
  }

  #[tokio::main]
  async fn main() -> anthropic::Result<()> {
      let client = Client::from_env()?;

      let tool_use_id = "toolu_01D7FLrfh4GYq7yT1ULFeyMV";

      let tool =
          BetaTool::for_type::<ReadFile>("read_file").description("Read a file in the repository.");

      let tool_use = BetaToolUseBlockParam::builder()
          .id(tool_use_id)
          .name("read_file")
          .input(json!({"path": "auth.py"}))
          .build();
      let tool_result = BetaToolResultBlockParam::new(tool_use_id)
          .content("from session import retry  # tokens last 3600s");

      let thinking = BetaThinkingConfigAdaptive::new().display(BetaThinkingDisplayMode::Updates);
      let params = MessageCreateParams::builder()
          .model(Model::ClaudeOpus5_5)
          .max_tokens(16_000)
          .thinking(thinking)
          .add_beta(AnthropicBeta::ThinkingDisplayUpdates2026_08_18)
          .system("Before each tool call, say what you found and what comes next.")
          .add_tool(tool)
          .messages([
              BetaMessageParam::user("Logins fail after an hour. Find out why."),
              // Claude's first response. Send it back whole, with
              // any thinking blocks.
              BetaMessageParam::assistant(vec![tool_use]),
              BetaMessageParam::user(vec![tool_result]),
          ])
          .build();
      let response = client.beta().messages().create(params).await?;

      for block in &response.content {
          match block {
              BetaContentBlock::Thinking(block) if !block.thinking.is_empty() => {
                  println!("Update: {}", block.thinking)
              }
              BetaContentBlock::ToolUse(block) => {
                  println!("Tool call: {}", block.name)
              }
              BetaContentBlock::Text(block) => println!("{}", block.text),
              _ => {}
          }
      }
      Ok(())
  }
  ```
</CodeGroup>

Claude doesn’t always write a progress update. It can skip the update, or write a short remark as a text block instead, so handle both cases.
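
One way to cover both cases is to pick a status line for each tool call: use the latest note before the call, whether it’s an update or a text remark, and fall back to the tool name. This is a minimal sketch over plain JSON blocks. The `status_lines` helper, the fallback wording, and the sample blocks are hypothetical.

```python
from typing import Any


def status_lines(content: list[dict[str, Any]]) -> list[str]:
    """Hypothetical helper: return one status line per tool call."""
    lines = []
    note = ""
    for block in content:
        if block["type"] == "thinking" and block["thinking"]:
            note = block["thinking"]  # progress update
        elif block["type"] == "text":
            note = block["text"]  # short remark written as text
        elif block["type"] == "tool_use":
            # No note before this call: fall back to the tool name.
            lines.append(note or f"Running {block['name']}")
            note = ""  # a note introduces only the next call
    return lines


# Illustrative blocks, trimmed to the fields used here.
call = {"type": "tool_use", "name": "read_file"}
with_update = [{"type": "thinking", "thinking": "Checking session.py."}, call]
with_remark = [{"type": "text", "text": "Opening session.py."}, call]
skipped = [{"type": "thinking", "thinking": ""}, call]

print(status_lines(with_update))  # ['Checking session.py.']
print(status_lines(with_remark))  # ['Opening session.py.']
print(status_lines(skipped))  # ['Running read_file']
```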

## Send the updates back

Add the whole response to `messages`, including its progress updates, as you would with any thinking block. The text that you see in a progress update is a summary. Sending the block back gives Claude its full note on the next request.
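
This minimal sketch shows one step of a tool loop that keeps every block, assuming the response content is a list of plain JSON dictionaries. The `append_turn` helper, the `run_tool` callback, the IDs, and the `signature` values are hypothetical placeholders.

```python
from typing import Any, Callable

Block = dict[str, Any]


def append_turn(
    messages: list[Block],
    content: list[Block],
    run_tool: Callable[[str, Block], str],
) -> None:
    """Hypothetical helper: record Claude's response, then any tool results."""
    # Keep the response whole: no filtering, even of empty thinking blocks.
    messages.append({"role": "assistant", "content": content})

    results = [
        {
            "type": "tool_result",
            "tool_use_id": block["id"],
            "content": run_tool(block["name"], block["input"]),
        }
        for block in content
        if block["type"] == "tool_use"
    ]
    if results:
        messages.append({"role": "user", "content": results})


messages: list[Block] = [
    {"role": "user", "content": "Logins fail after an hour. Find out why."}
]
# Illustrative response with placeholder signatures and ID.
content = [
    {"type": "thinking", "thinking": "", "signature": "sig-1"},
    {"type": "thinking", "thinking": "Checking session.py.", "signature": "sig-2"},
    {
        "type": "tool_use",
        "id": "toolu_example",
        "name": "read_file",
        "input": {"path": "session.py"},
    },
]
# Stub tool runner that stands in for reading the file.
append_turn(messages, content, lambda name, args: f"contents of {args['path']}")
print([message["role"] for message in messages])  # ['user', 'assistant', 'user']
```

Filter blocks only when you decide what to display, not when you build `messages`.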

## Ask for more updates

Say in the system prompt when you want progress updates, such as before the first tool call and at the end. Claude writes fewer updates at higher [effort](https://platform.claude.com/docs/en/build-with-claude/effort) and in long chains of tool calls. If a turn still goes quiet, follow [Reminding a quiet agent to send progress updates](https://platform.claude.com/docs/en/build-with-claude/thinking/examples/reminding-a-quiet-agent-to-send-progress-updates).
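
This sketch pairs a system prompt with a check that detects a quiet turn by counting the latest tool-calling steps that had no note. It stops at detection and doesn’t send the reminder. The prompt wording, the helper names, and the limit of three steps are assumptions to tune for your app.

```python
from typing import Any

Block = dict[str, Any]

# Assumed wording: name the moments when you want a note.
SYSTEM_PROMPT = (
    "Write a short progress update before the first tool call and at the end. "
    "Say what you found and what comes next."
)
QUIET_LIMIT = 3  # hypothetical threshold


def is_silent(content: list[Block]) -> bool:
    """True if the response calls a tool and has no update or remark."""
    has_call = any(block["type"] == "tool_use" for block in content)
    has_note = any(block.get("thinking") or block.get("text") for block in content)
    return has_call and not has_note


def silent_streak(responses: list[list[Block]]) -> int:
    """Count silent steps, from the latest response backward."""
    streak = 0
    for content in reversed(responses):
        if not is_silent(content):
            break
        streak += 1
    return streak


# Illustrative history: one step with an update, then three without.
call = {"type": "tool_use", "name": "read_file"}
noted = [{"type": "thinking", "thinking": "Reading auth.py."}, call]
quiet = [{"type": "thinking", "thinking": ""}, call]
history = [noted, quiet, quiet, quiet]

needs_reminder = silent_streak(history) >= QUIET_LIMIT
print(needs_reminder)  # True
```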

## Considerations

* **Cost:** Progress updates are billed as output tokens at their full length, whether or not you show them. [Thinking pricing](https://platform.claude.com/docs/en/build-with-claude/thinking/pricing) has the usage fields.
* **Timing:** In a stream, a pause of several seconds before a progress update is normal.
* **Interrupted responses:** A response that’s cut off can end with a progress update that says so. [Progress updates reference](https://platform.claude.com/docs/en/build-with-claude/thinking/progress-updates/reference) shows how to continue.
* **Related feature:** [Interleaved thinking](https://platform.claude.com/docs/en/build-with-claude/thinking/interleaved) is reasoning between tool calls. A response can have interleaved thinking, progress updates, or both.
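
For the timing point, an app can keep the current status line on screen during a pause and replace it only when a full update arrives. This minimal sketch assumes that updates stream with the same events as other thinking blocks (`content_block_start`, `thinking_delta`, `content_block_stop`). Check the reference page for the exact behavior. The `stream_updates` helper and the sample events are hypothetical.

```python
from typing import Any, Iterable, Iterator


def stream_updates(events: Iterable[dict[str, Any]]) -> Iterator[str]:
    """Hypothetical helper: yield each non-empty thinking block once it ends."""
    # Assumption: updates use the standard thinking stream events.
    buffers: dict[int, str] = {}
    for event in events:
        kind = event["type"]
        if kind == "content_block_start":
            if event["content_block"]["type"] == "thinking":
                buffers[event["index"]] = ""
        elif kind == "content_block_delta":
            if event["delta"]["type"] == "thinking_delta":
                buffers[event["index"]] += event["delta"]["thinking"]
        elif kind == "content_block_stop":
            # Reasoning blocks stay empty, so they yield nothing.
            text = buffers.pop(event["index"], "")
            if text:
                yield text


def delta(index: int, text: str) -> dict[str, Any]:
    """Build a sample thinking delta event."""
    return {
        "type": "content_block_delta",
        "index": index,
        "delta": {"type": "thinking_delta", "thinking": text},
    }


# Illustrative stream: an empty reasoning block, then an update in two parts.
events = [
    {"type": "content_block_start", "index": 0, "content_block": {"type": "thinking"}},
    {"type": "content_block_stop", "index": 0},
    {"type": "content_block_start", "index": 1, "content_block": {"type": "thinking"}},
    delta(1, "Checking "),
    delta(1, "session.py."),
    {"type": "content_block_stop", "index": 1},
]

updates = list(stream_updates(events))
print(updates)  # ['Checking session.py.']
```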

## Reference

<CardGroup cols={2}>
  <Card title="Progress updates reference" icon="file" href="https://platform.claude.com/docs/en/build-with-claude/thinking/progress-updates/reference">
    Which models write progress updates, where the blocks sit, how they stream, and how to handle responses that stop early.
  </Card>
</CardGroup>

## Examples

<CardGroup cols={2}>
  <Card title="Reminding a quiet agent to send progress updates" icon="message" href="https://platform.claude.com/docs/en/build-with-claude/thinking/examples/reminding-a-quiet-agent-to-send-progress-updates">
    Count silent tool-calling steps, and send a turn-scoped system message that asks Claude for an update.
  </Card>
</CardGroup>

## Availability

Progress updates are in beta on select models and are eligible for zero data retention.

### API support

* **[Messages API](https://platform.claude.com/docs/en/build-with-claude/working-with-messages)**: Set `thinking.display` to `"updates"`.
* **[Managed Agents](https://platform.claude.com/docs/en/managed-agents/overview)**: Not available. An agent has no `thinking` field, so it has no display setting.

#### Claude API, [Claude Models on Google Cloud (Anthropic managed)](https://platform.claude.com/docs/en/build-with-claude/claude-models-on-google-cloud/anthropic-managed), [Claude Models on Google Cloud (Google managed)](https://platform.claude.com/docs/en/build-with-claude/claude-models-on-google-cloud/google-managed), [Microsoft Foundry (hosted on Anthropic)](https://platform.claude.com/docs/en/build-with-claude/claude-in-microsoft-foundry)

| API | Status | Models |
| ----- | ----- | ----- |
| [Messages API](https://platform.claude.com/docs/en/build-with-claude/working-with-messages) | Beta | [Claude Fable 5.2](https://platform.claude.com/docs/en/models/fable-5-2/overview), [Claude Mythos 5.2](https://platform.claude.com/docs/en/models/mythos-5-2/overview), [Claude Fable 5.1](https://platform.claude.com/docs/en/models/fable-5-1/overview), [Claude Mythos 5.1](https://platform.claude.com/docs/en/models/mythos-5-1/overview), [Claude Fable 5](https://platform.claude.com/docs/en/models/fable-5/overview), [Claude Opus 5.6](https://platform.claude.com/docs/en/models/opus-5-6/overview), [Claude Opus 5.5](https://platform.claude.com/docs/en/models/opus-5-5/overview), [Claude Sonnet 5.6](https://platform.claude.com/docs/en/models/sonnet-5-6/overview), [Claude Sonnet 5.5](https://platform.claude.com/docs/en/models/sonnet-5-5/overview) |

#### [Amazon Bedrock](https://platform.claude.com/docs/en/build-with-claude/claude-in-amazon-bedrock)

| API | Status | Models |
| ----- | ----- | ----- |
| [Messages API](https://platform.claude.com/docs/en/build-with-claude/working-with-messages) | Beta | Claude Fable 5.1, Claude Mythos 5.1, Claude Fable 5, Claude Opus 5.5, Claude Sonnet 5.5 |

#### [Amazon Bedrock (bedrock-runtime)](https://platform.claude.com/docs/en/build-with-claude/claude-on-amazon-bedrock-legacy)

| API | Status | Models |
| ----- | ----- | ----- |
| [Messages API](https://platform.claude.com/docs/en/build-with-claude/working-with-messages) | Beta<sup>1</sup> | Claude Fable 5.2, Claude Mythos 5.2, Claude Fable 5.1, Claude Mythos 5.1, Claude Fable 5, Claude Opus 5.6, Claude Opus 5.5, Claude Sonnet 5.6, Claude Sonnet 5.5 |

1. Send the beta in the `anthropic_beta` array of the request body.
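
This minimal sketch builds a request body with the beta in the `anthropic_beta` array. The `anthropic_version` value is an assumption, so check the Amazon Bedrock page for the current one.

```python
import json

body = json.dumps(
    {
        # Assumption: confirm the version string in the Amazon Bedrock docs.
        "anthropic_version": "bedrock-2023-05-31",
        # The beta goes in the request body on bedrock-runtime.
        "anthropic_beta": ["thinking-display-updates-2026-08-18"],
        "max_tokens": 16000,
        "thinking": {"type": "adaptive", "display": "updates"},
        "messages": [
            {
                "role": "user",
                "content": "Logins fail after an hour. Find out why.",
            }
        ],
    }
)
```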

#### [Claude Platform on AWS](https://platform.claude.com/docs/en/build-with-claude/claude-platform-on-aws)

| API | Status | Models |
| ----- | ----- | ----- |
| [Messages API](https://platform.claude.com/docs/en/build-with-claude/working-with-messages) | Beta | Claude Fable 5.2, Claude Fable 5.1, Claude Fable 5, Claude Opus 5.6, Claude Opus 5.5, Claude Sonnet 5.6, Claude Sonnet 5.5 |

#### [Microsoft Foundry (hosted on Azure)](https://platform.claude.com/docs/en/build-with-claude/claude-in-microsoft-foundry)

| API | Status | Models |
| ----- | ----- | ----- |
| [Messages API](https://platform.claude.com/docs/en/build-with-claude/working-with-messages) | Beta | Claude Opus 5.5, Claude Sonnet 5.6, Claude Sonnet 5.5 |

### Required beta headers

[Beta headers overview](https://platform.claude.com/docs/en/api/beta-headers)

Beta headers allow you to access experimental features and new model capabilities before they become part of the standard API.

* `thinking-display-updates-2026-08-18`

### Data handling

[Data handling overview](https://platform.claude.com/docs/en/manage-claude/api-and-data-retention#feature-eligibility)

| Item | Zero data retention |
| ----- | ----- |
| Status | Eligible (restrictions apply to [Covered Models](https://platform.claude.com/docs/en/manage-claude/api-and-data-retention#model-specific-data-retention-requirements)) |

Applicable endpoints:

* `/v1/messages` with `thinking`