---
title: Thinking FAQ
url: https://platform.claude.com/docs/en/build-with-claude/thinking/faq
description: Short answers about what thinking shows, what it costs, and what to store and send back.
featureMetadata:
  status: stable
  zdr:
    eligibility: eligible
    note: Restrictions apply to [Covered Models](https://platform.claude.com/docs/en/manage-claude/api-and-data-retention#model-specific-data-retention-requirements).
  supportedModels:
    - claude-fable-5-2
    - claude-mythos-5-2
    - claude-fable-5-1
    - claude-mythos-5-1
    - claude-fable-5
    - claude-mythos-5
    - claude-mythos-preview
    - claude-opus-5-6
    - claude-opus-5-5
    - claude-opus-5
    - claude-sonnet-5-6
    - claude-sonnet-5-5
    - claude-sonnet-5
    - claude-haiku-5-5
    - claude-haiku-4-5-20251001
    - claude-opus-4-8
    - claude-opus-4-7
    - claude-opus-4-6
    - claude-sonnet-4-6
    - claude-opus-4-5-20251101
  supportedPlatforms:
    Claude API: stable
    Amazon Bedrock: stable
    Amazon Bedrock (bedrock-runtime): stable
    Claude Platform on AWS: stable
    Claude Models on Google Cloud (Anthropic managed): stable
    Claude Models on Google Cloud (Google managed): stable
    Microsoft Foundry: stable
---

## Is the text in a thinking block what Claude actually thought?

No, it’s a summary. A different model writes the summary from Claude’s full thinking and keeps the key ideas. No `display` value returns the raw thinking. In the rare case that you need the raw thinking, [contact Anthropic sales](mailto:sales@anthropic.com).
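
If you show thinking text to users, you might label it as a summary. This minimal sketch assumes that a thinking block carries its text in a `thinking` field. The `render` helper and the sample content are hypothetical.

```python
def render(content: list[dict]) -> str:
    """Hypothetical helper: label thinking text as a summary, then show the answer."""
    lines = []
    for block in content:
        # Assumption: the summary text is in the block's "thinking" field.
        if block["type"] == "thinking" and block["thinking"]:
            lines.append(f"Thinking summary: {block['thinking']}")
        elif block["type"] == "text":
            lines.append(block["text"])
    return "\n".join(lines)


# Hypothetical response content, with a placeholder signature.
content = [
    {"type": "thinking", "thinking": "Multiply 12 by 12.", "signature": "placeholder"},
    {"type": "text", "text": "144"},
]
print(render(content))
```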

## Does hiding thinking make a response cheaper or faster?

It can be faster when you stream, but it isn’t cheaper. You pay for the full thinking with any `display` value. With `"omitted"`, the API sends no thinking text ahead of a streamed answer, so the answer can start sooner.
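
A minimal sketch of two streamed request bodies that differ only in `display`. It assumes that `display` sits inside the `thinking` field and that `"summarized"` is the value that returns summaries. The `build_request` helper, the model choice, and the `max_tokens` value are illustrative.

```python
def build_request(prompt: str, display: str) -> dict:
    """Hypothetical helper: build a streamed request body with a given display value."""
    return {
        "model": "claude-opus-4-6",  # Illustrative choice of model.
        "max_tokens": 16000,  # Illustrative limit.
        "stream": True,
        # Assumption: display is a key of the thinking field.
        "thinking": {"type": "adaptive", "display": display},
        "messages": [{"role": "user", "content": prompt}],
    }


# Both requests are billed for the full thinking.
shown = build_request("Plan a database migration.", "summarized")
hidden = build_request("Plan a database migration.", "omitted")
```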

## Does Claude think on every request?

No. With [adaptive thinking](https://platform.claude.com/docs/en/build-with-claude/thinking/adaptive), Claude determines for each request whether to think. One conversation can have turns with thinking and turns without it. Claude Fable 5.2 thinks before almost every reply at `high` effort and higher.
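
Because a turn might have no thinking block, it’s safer to select blocks by type than by position. In this minimal sketch, the `answer_text` helper and both sample turns are hypothetical.

```python
def answer_text(content: list[dict]) -> str:
    """Hypothetical helper: join the text blocks, whether or not thinking came first."""
    return "".join(block["text"] for block in content if block["type"] == "text")


# Hypothetical turns from one conversation.
with_thinking = [
    {"type": "thinking", "thinking": "Check each case.", "signature": "placeholder"},
    {"type": "text", "text": "The proof holds."},
]
without_thinking = [{"type": "text", "text": "You're welcome."}]

for turn in (with_thinking, without_thinking):
    print(answer_text(turn))
```

Code that reads `content[1]` for the answer would fail on the second turn, which has only one block.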

## Does thinking make every answer better?

No. Thinking helps most when the answer depends on a series of steps, as in math, coding, analysis, and agent work. A lookup or a short label gains little from it, and Claude thinks little on those requests. Thinking doesn’t add facts that Claude lacks.

## Do I still need to ask Claude to think step by step?

No. Start without that instruction, because thinking already does that work. If answers are shallow, raise [effort](https://platform.claude.com/docs/en/build-with-claude/effort) first. If they’re still shallow, [steer thinking from the prompt](https://platform.claude.com/docs/en/build-with-claude/thinking/adaptive#steer-thinking-from-the-prompt).
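
One way to raise effort without changing the prompt is sketched here. It assumes that effort goes in `output_config.effort` and that the model accepts the levels in `EFFORT_LEVELS`, which can vary by model. The `raise_effort` helper and the request values are hypothetical.

```python
import copy

# Assumption: the levels this model accepts, from lowest to highest.
EFFORT_LEVELS = ["low", "medium", "high", "max"]


def raise_effort(request: dict) -> dict:
    """Hypothetical helper: copy the request with effort one level higher."""
    current = EFFORT_LEVELS.index(request["output_config"]["effort"])
    retry = copy.deepcopy(request)
    # Stay at the top level if the request is already there.
    next_index = min(current + 1, len(EFFORT_LEVELS) - 1)
    retry["output_config"]["effort"] = EFFORT_LEVELS[next_index]
    return retry


request = {
    "model": "claude-opus-4-6",  # Illustrative choice of model.
    "max_tokens": 16000,
    "thinking": {"type": "adaptive"},
    "output_config": {"effort": "medium"},  # Assumed location of effort.
    "messages": [{"role": "user", "content": "Find the bug in this scheduler."}],
}
retry = raise_effort(request)
print(retry["output_config"]["effort"])  # high
```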

## Do I have to store thinking blocks and send them back?

Yes, during a tool loop. In other turns, it’s recommended, because models that keep earlier blocks use that reasoning. For the rules, see [Send thinking blocks back](https://platform.claude.com/docs/en/build-with-claude/thinking/reference/blocks#send-thinking-blocks-back) in Thinking blocks.
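
A simple way to meet this rule in a tool loop is to send back the whole assistant content. This minimal sketch assumes one tool call per turn. The `append_tool_result` helper, the `get_stock` tool, the ID, and the sample values are hypothetical.

```python
def append_tool_result(
    messages: list[dict], content: list[dict], result: str
) -> list[dict]:
    """Hypothetical helper: add the assistant turn and its tool result to the history."""
    # Assumption: the response has exactly one tool_use block.
    tool_use = next(block for block in content if block["type"] == "tool_use")
    tool_result = {
        "type": "tool_result",
        "tool_use_id": tool_use["id"],
        "content": result,
    }
    return messages + [
        # Send every block back, including thinking blocks, without edits.
        {"role": "assistant", "content": content},
        {"role": "user", "content": [tool_result]},
    ]


# Hypothetical history and response content.
messages = [{"role": "user", "content": "How many bolts are in stock?"}]
content = [
    {"type": "thinking", "thinking": "Look up the stock.", "signature": "placeholder"},
    {"type": "tool_use", "id": "tool_1", "name": "get_stock", "input": {"item": "bolt"}},
]
messages = append_tool_result(messages, content, "42")
```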

## Can I send thinking blocks to another model or platform?

Yes, send them unchanged. If the model can’t read a block, the API drops it and doesn’t bill you for it. [Switch models and back](https://platform.claude.com/docs/en/build-with-claude/preserved-thinking#switching-models) explains which switches keep the reasoning.
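
In code, a switch can be as small as changing `model` and leaving the history alone. This minimal sketch assumes that both models accept the rest of the request. The `switch_model` helper, the model pair, and the messages are illustrative, and the sketch doesn’t imply that this pair keeps the reasoning.

```python
def switch_model(request: dict, model: str) -> dict:
    """Hypothetical helper: change the model and keep the history as it is."""
    # Don't filter thinking blocks. The API drops the ones the model can't read.
    return {**request, "model": model}


thinking = {"type": "thinking", "thinking": "Compare plans.", "signature": "placeholder"}
request = {
    "model": "claude-opus-4-6",  # Illustrative starting model.
    "max_tokens": 16000,
    "thinking": {"type": "adaptive"},
    "messages": [
        {"role": "user", "content": "Which plan is safer?"},
        {"role": "assistant", "content": [thinking, {"type": "text", "text": "Plan A."}]},
        {"role": "user", "content": "Why?"},
    ],
}
# Assumption: the second model accepts the same thinking and max_tokens values.
switched = switch_model(request, "claude-sonnet-4-6")
```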

## How is thinking different from effort?

Thinking is the work that Claude does before it answers. [Effort](https://platform.claude.com/docs/en/build-with-claude/effort) sets how many tokens Claude spends on the whole response, which includes how often and how deeply it thinks. `adaptive` is a thinking type, not an effort level.
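
The two settings are separate fields in a request. This minimal sketch assumes that effort goes in `output_config.effort`. The model, the `max_tokens` value, and the prompt are illustrative.

```python
request = {
    "model": "claude-opus-4-6",  # Illustrative choice of model.
    "max_tokens": 16000,
    # Thinking type: Claude determines whether to think on this request.
    "thinking": {"type": "adaptive"},
    # Effort level (assumed location): applies to the whole response.
    "output_config": {"effort": "high"},
    "messages": [{"role": "user", "content": "Review this caching design."}],
}
print(request["thinking"]["type"], request["output_config"]["effort"])  # adaptive high
```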

## More on thinking

<CardGroup cols={2}>
  <Card title="Thinking" icon="brain" href="https://platform.claude.com/docs/en/build-with-claude/thinking">
    Let Claude reason through a problem before it answers, and choose how much of that reasoning you see.
  </Card>

  <Card title="Pricing" icon="coins" href="https://platform.claude.com/docs/en/build-with-claude/thinking/pricing">
    How thinking tokens are billed, where the response reports them, and how to limit what thinking costs.
  </Card>

  <Card title="Troubleshooting" icon="tool" href="https://platform.claude.com/docs/en/build-with-claude/thinking-troubleshooting">
    Fix empty or missing thinking blocks, cut-off answers, lost cache hits, and errors about thinking blocks.
  </Card>
</CardGroup>

## Reference

<CardGroup cols={2}>
  <Card title="Thinking configuration" icon="file" href="https://platform.claude.com/docs/en/build-with-claude/thinking/reference/configuration">
    The `thinking` field, what each model does with each value, display defaults, and the limits that apply with thinking.
  </Card>

  <Card title="Thinking blocks" icon="file" href="https://platform.claude.com/docs/en/build-with-claude/thinking/reference/blocks">
    The thinking and redacted thinking blocks in a response, their summaries and signatures, how they stream, and how to send them back.
  </Card>

  <Card title="Thinking with tool use" icon="file" href="https://platform.claude.com/docs/en/build-with-claude/thinking/reference/tool-use">
    How thinking works in a tool loop: which blocks to send back, changes during a turn, tool choice, and where thinking appears.
  </Card>

  <Card title="Thinking context and caching" icon="file" href="https://platform.claude.com/docs/en/build-with-claude/thinking/reference/context-and-caching">
    Which earlier thinking blocks each model keeps, how thinking counts against the context window, and what invalidates the prompt cache.
  </Card>
</CardGroup>

## Examples

<CardGroup cols={2}>
  <Card title="Streaming thinking summaries" icon="lightbulb" href="https://platform.claude.com/docs/en/build-with-claude/thinking/examples/streaming-thinking-summaries">
    Show a summary of Claude’s thinking as it arrives, and then the answer.
  </Card>

  <Card title="Build an agent that thinks across tool calls" icon="graduation-cap" href="https://platform.claude.com/docs/en/build-with-claude/thinking/examples/think-with-tools-across-turns">
    Build a small inventory agent that reasons between tool calls and keeps its reasoning from one turn to the next.
  </Card>
</CardGroup>