---
title: Thinking pricing
url: https://platform.claude.com/docs/en/build-with-claude/thinking/pricing
description: How thinking tokens are billed, where the response reports them, and how to limit what thinking costs.
featureMetadata:
  status: stable
  zdr:
    eligibility: eligible
    note: Restrictions apply to [Covered Models](https://platform.claude.com/docs/en/manage-claude/api-and-data-retention#model-specific-data-retention-requirements).
  supportedModels:
    - claude-fable-5-2
    - claude-mythos-5-2
    - claude-fable-5-1
    - claude-mythos-5-1
    - claude-fable-5
    - claude-mythos-5
    - claude-mythos-preview
    - claude-opus-5-6
    - claude-opus-5-5
    - claude-opus-5
    - claude-sonnet-5-6
    - claude-sonnet-5-5
    - claude-sonnet-5
    - claude-haiku-5-5
    - claude-haiku-4-5-20251001
    - claude-opus-4-8
    - claude-opus-4-7
    - claude-opus-4-6
    - claude-sonnet-4-6
    - claude-opus-4-5-20251101
  supportedPlatforms:
    Claude API: stable
    Amazon Bedrock: stable
    Amazon Bedrock (bedrock-runtime): stable
    Claude Platform on AWS: stable
    Claude Models on Google Cloud (Anthropic managed): stable
    Claude Models on Google Cloud (Google managed): stable
    Microsoft Foundry: stable
---

## Rates

Thinking has no separate price. The tokens that Claude uses to think are billed as output tokens, whether or not the response shows them. Thinking blocks from earlier turns that stay in the context are billed as input tokens. You aren’t charged for the tokens used to write the thinking summary.
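
These rules can be sketched as one formula for a single request, assuming no prompt caching and no other model calls. The symbols are illustrative names, not API fields: $r_{\text{in}}$ and $r_{\text{out}}$ are the model’s rates per million tokens, $T_{\text{kept}}$ is the full length of the earlier thinking that stays in the context, $T_{\text{input}}$ is all other input, $T_{\text{thinking}}$ is this request’s full thinking, and $T_{\text{other}}$ is the rest of its output.

$$
\text{cost} = \frac{r_{\text{in}}\,\left(T_{\text{input}} + T_{\text{kept}}\right) + r_{\text{out}}\,\left(T_{\text{thinking}} + T_{\text{other}}\right)}{10^{6}}
$$

The thinking summary has no term because it adds nothing to the bill.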

For each model’s token prices, see [Pricing](https://platform.claude.com/docs/en/about-claude/pricing#model-pricing).

## How usage is counted

`usage.output_tokens` is the number of output tokens billed for the response. It includes the full thinking, so it doesn’t match the token count of the text that you can see. `usage.output_tokens_details.thinking_tokens` is the part of that total that went to thinking.

```json Response
{
  "usage": {
    "input_tokens": 64,
    "output_tokens": 505,
    "output_tokens_details": {
      "thinking_tokens": 163
    }
  }
}
```
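
Because `thinking_tokens` is part of `output_tokens`, you subtract it rather than add it. This is a minimal sketch that splits the response above into thinking and everything else. The helper name `split_output` is hypothetical, and treating a missing `output_tokens_details` as zero thinking is an assumption.

```python
import json


def split_output(usage: dict) -> tuple[int, int]:
    """Hypothetical helper: return (thinking tokens, all other output tokens)."""
    total = usage["output_tokens"]  # Billed total, thinking included.
    # Assumption: no details object means that no thinking was reported.
    details = usage.get("output_tokens_details") or {}
    thinking = details.get("thinking_tokens", 0)
    return thinking, total - thinking


response = json.loads("""
{
  "usage": {
    "input_tokens": 64,
    "output_tokens": 505,
    "output_tokens_details": {"thinking_tokens": 163}
  }
}
""")

thinking, other = split_output(response["usage"])
print(thinking, other)  # 163 342
print(f"{thinking / (thinking + other):.0%} of output was thinking")  # 32% of output was thinking
```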

* **Display:** The bill is the same for every `display` value. Hiding the thinking text doesn’t lower it.
* **Earlier turns:** A thinking block that stays in the context counts as input at the length of the full thinking, not of its summary. [Blocks kept by model](https://platform.claude.com/docs/en/build-with-claude/thinking/reference/context-and-caching#blocks-kept-by-model), in Thinking context and caching, lists which models keep them.
* **Dropped blocks:** A block that the API strips or drops isn’t billed.
* **System prompt:** While thinking is active, the API adds a system prompt that supports it.
* **Streaming:** `output_tokens_details` arrives only in the final `message_delta` event.
* **Other model calls:** `output_tokens` and `thinking_tokens` both leave out compaction summaries, advisor calls, and attempts before a fallback. Those calls appear as entries in `usage.iterations`, and the entries have no thinking count of their own. See [Count compaction usage](https://platform.claude.com/docs/en/build-with-claude/compaction-on-demand#understanding-usage), [Advisor tool usage and billing](https://platform.claude.com/docs/en/agents-and-tools/tool-use/advisor-tool#usage-and-billing), and [Server-side fallback pricing](https://platform.claude.com/docs/en/build-with-claude/refusals-and-fallback/server-side-fallback/pricing).
* **Progress updates:** [Progress updates](https://platform.claude.com/docs/en/build-with-claude/thinking/progress-updates) count toward `output_tokens` at their full length and aren’t part of `thinking_tokens`.
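
The streaming rule means that you can’t read the thinking count until the stream ends. This is a minimal sketch, assuming that the events are already parsed into dictionaries and that each `message_delta` event carries its counts in a top-level `usage` field. The helper name `streamed_thinking_tokens` is hypothetical, and the event list is a trimmed, illustrative stream rather than real output.

```python
from collections.abc import Iterable
from typing import Optional


def streamed_thinking_tokens(events: Iterable[dict]) -> Optional[int]:
    """Hypothetical helper: read thinking_tokens from the final message_delta."""
    last_usage = None
    for event in events:
        # Overwrite on each message_delta so that only the final one is kept.
        # Assumption: the counts sit in a top-level "usage" field.
        if event["type"] == "message_delta":
            last_usage = event.get("usage")
    details = (last_usage or {}).get("output_tokens_details") or {}
    # None means that the count never arrived, for example if the stream broke off.
    return details.get("thinking_tokens")


# Illustrative events, trimmed to the fields that the helper reads.
events = [
    {"type": "message_start"},
    {"type": "content_block_delta"},
    {
        "type": "message_delta",
        "usage": {
            "output_tokens": 505,
            "output_tokens_details": {"thinking_tokens": 163},
        },
    },
    {"type": "message_stop"},
]

print(streamed_thinking_tokens(events))  # 163
print(streamed_thinking_tokens(events[:2]))  # None
```

Returning `None` instead of 0 keeps an interrupted stream from looking like a response with no thinking.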

## Worked example

Suppose Claude Opus 5.5 gets a 2,000-token prompt, thinks for 3,000 tokens, and writes a 500-token answer. Its rates in USD are $4 per million input tokens and $20 per million output tokens.

| Part | Tokens | Billed as | Cost in USD |
| ----- | ----- | ----- | ----- |
| Prompt | 2,000 | Input | $0.008 |
| Thinking | 3,000 | Output | $0.06 |
| Answer | 500 | Output | $0.01 |

Thinking is the largest part of this bill, at $0.06 of the $0.078 total. On the next turn, those 3,000 tokens come back as input, along with the prompt and the answer.
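
The arithmetic for both turns can be sketched as follows, using the rates and token counts from the table. The helper name `cost_usd` is hypothetical. The sketch assumes no prompt caching, and it prices only the history that the next turn carries, not the new message or the new response.

```python
from decimal import Decimal

INPUT_RATE = Decimal(4)  # USD per million input tokens.
OUTPUT_RATE = Decimal(20)  # USD per million output tokens.
MILLION = Decimal(1_000_000)


def cost_usd(input_tokens: int, output_tokens: int) -> Decimal:
    """Hypothetical helper: price a token count. Assumes no prompt caching."""
    return (input_tokens * INPUT_RATE + output_tokens * OUTPUT_RATE) / MILLION


prompt, thinking, answer = 2_000, 3_000, 500

# First turn: thinking and answer are both billed as output.
first_turn = cost_usd(prompt, thinking + answer)

# Next turn: the whole history is billed as input, with thinking at full length.
history_kept = cost_usd(prompt + thinking + answer, 0)

# For comparison: the same history if the thinking block is dropped and not billed.
history_dropped = cost_usd(prompt + answer, 0)

print(f"{first_turn:.3f}")  # 0.078
print(f"{history_kept:.3f}")  # 0.022
print(f"{history_dropped:.3f}")  # 0.010
```

`Decimal` avoids the rounding drift that binary floats can add when you sum many small charges.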

## Controlling spend

* **Lower effort:** Claude thinks less often and more briefly at a lower [effort](https://platform.claude.com/docs/en/build-with-claude/effort) level. Quality can drop on hard tasks, so compare levels on your own prompts.
* **Cache the conversation:** [Prompt caching](https://platform.claude.com/docs/en/build-with-claude/prompt-caching) bills earlier turns, thinking included, at the cache read rate. Keep the thinking settings the same from request to request so that the cache keeps matching.
* **Clear earlier thinking:** [Thinking block clearing](https://platform.claude.com/docs/en/build-with-claude/context-editing#thinking-block-clearing) removes blocks from earlier turns. Claude loses that reasoning, and the cache misses from the first cleared block.
* **Cap each request:** `max_tokens` is a hard limit on thinking and text together. A limit that’s too low cuts off the answer. Each request in a tool loop has its own limit, so `max_tokens` doesn’t cap the loop as a whole.
* **Pace a whole task:** A [task budget](https://platform.claude.com/docs/en/build-with-claude/task-budgets) tells Claude how many tokens an agent loop has. It’s a target, not a cap.
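
Since `max_tokens` applies per request and a task budget is only a target, a hard limit on a whole loop is something you can track in your own code. This is a minimal sketch of a client-side guard, not an API feature. The names `run_loop`, `send`, `fake_send`, `per_request`, and `loop_limit` are hypothetical, and the token counts are placeholders. It assumes that `send` makes one request, handles any tool results, and returns the response as a dictionary with `usage` and `stop_reason`.

```python
from collections.abc import Callable


def run_loop(
    send: Callable[[int], dict], per_request: int, loop_limit: int
) -> tuple[int, str]:
    """Hypothetical guard: return (output tokens spent, reason for stopping)."""
    spent = 0
    # Start a request only if its full max_tokens still fits under the limit.
    while spent + per_request <= loop_limit:
        response = send(per_request)  # per_request is passed as max_tokens.
        spent += response["usage"]["output_tokens"]  # Thinking included.
        if response["stop_reason"] != "tool_use":
            return spent, response["stop_reason"]
    return spent, "loop_limit"  # Label made up for this sketch, not an API value.


def fake_send(max_tokens: int) -> dict:
    """Stand-in for a real request: always asks for another tool call."""
    return {
        "usage": {"output_tokens": min(3_500, max_tokens)},
        "stop_reason": "tool_use",
    }


print(run_loop(fake_send, per_request=4_000, loop_limit=10_000))  # (7000, 'loop_limit')
```

Stopping early, rather than shrinking `max_tokens` to fit what’s left, avoids a last request whose answer is cut off. The guard counts only `output_tokens`, so it leaves out input and the calls in `usage.iterations`.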

## More on thinking

<CardGroup cols={2}>
  <Card title="Thinking" icon="brain" href="https://platform.claude.com/docs/en/build-with-claude/thinking">
    Let Claude reason through a problem before it answers, and choose how much of that reasoning you see.
  </Card>

  <Card title="Troubleshooting" icon="tool" href="https://platform.claude.com/docs/en/build-with-claude/thinking-troubleshooting">
    Fix empty or missing thinking blocks, cut-off answers, lost cache hits, and errors about thinking blocks.
  </Card>

  <Card title="FAQ" icon="help" href="https://platform.claude.com/docs/en/build-with-claude/thinking/faq">
    Short answers about what thinking shows, what it costs, and what to store and send back.
  </Card>
</CardGroup>

## Reference

<CardGroup cols={2}>
  <Card title="Thinking configuration" icon="file" href="https://platform.claude.com/docs/en/build-with-claude/thinking/reference/configuration">
    The `thinking` field, what each model does with each value, display defaults, and the limits that apply with thinking.
  </Card>

  <Card title="Thinking blocks" icon="file" href="https://platform.claude.com/docs/en/build-with-claude/thinking/reference/blocks">
    The thinking and redacted thinking blocks in a response, their summaries and signatures, how they stream, and how to send them back.
  </Card>

  <Card title="Thinking with tool use" icon="file" href="https://platform.claude.com/docs/en/build-with-claude/thinking/reference/tool-use">
    How thinking works in a tool loop, with the blocks to send back, changes during a turn, tool choice, and where thinking appears.
  </Card>

  <Card title="Thinking context and caching" icon="file" href="https://platform.claude.com/docs/en/build-with-claude/thinking/reference/context-and-caching">
    Which earlier thinking blocks each model keeps, how thinking counts against the context window, and what invalidates the prompt cache.
  </Card>
</CardGroup>

## Examples

<CardGroup cols={2}>
  <Card title="Streaming thinking summaries" icon="lightbulb" href="https://platform.claude.com/docs/en/build-with-claude/thinking/examples/streaming-thinking-summaries">
    Show a summary of Claude’s thinking as it arrives, and then the answer.
  </Card>

  <Card title="Build an agent that thinks across tool calls" icon="graduation-cap" href="https://platform.claude.com/docs/en/build-with-claude/thinking/examples/think-with-tools-across-turns">
    Build a small inventory agent that reasons between tool calls and keeps its reasoning from one turn to the next.
  </Card>
</CardGroup>