---
title: Thinking titles
url: https://platform.claude.com/docs/en/build-with-claude/thinking/titles
description: Stream short status lines that say what Claude is working on while it thinks.
featureMetadata:
  status: beta
  betaHeader: thinking-display-titles-2026-12-01
  zdr:
    eligibility: eligible
    note: Restrictions apply to [Covered Models](https://platform.claude.com/docs/en/manage-claude/api-and-data-retention#model-specific-data-retention-requirements).
  supportedModels:
    - claude-fable-5-2
    - claude-mythos-5-2
    - claude-fable-5-1
    - claude-mythos-5-1
    - claude-fable-5
    - claude-mythos-5
    - claude-mythos-preview
    - claude-opus-5-6
    - claude-opus-5-5
    - claude-opus-5
    - claude-sonnet-5-6
    - claude-sonnet-5-5
    - claude-sonnet-5
    - claude-haiku-5-5
    - claude-haiku-4-5-20251001
    - claude-opus-4-8
    - claude-opus-4-7
    - claude-opus-4-6
    - claude-sonnet-4-6
    - claude-opus-4-5-20251101
  supportedPlatforms:
    Claude API: beta
    Amazon Bedrock: beta
    Amazon Bedrock (bedrock-runtime):
      availability: beta
      note: Claude 4.6 and earlier models might reject the beta header with a 400 error.
    Claude Platform on AWS: beta
    Claude Models on Google Cloud (Anthropic managed): beta
    Claude Models on Google Cloud (Google managed): beta
    Microsoft Foundry: beta
---

> **Thinking titles are in beta:** Send the `thinking-display-titles-2026-12-01` beta header with each request.

**API support**: Usage differs by product.

* **Messages API**: Stream the request, and set `thinking.display` to `"titles"`.
* **Managed Agents**: Not available. An agent has no `thinking` field, so it has no display setting.

A thinking title is a short status line that says what Claude is working on. Titles stream while Claude thinks, so your interface can show progress during long reasoning.

## When to use thinking titles

Use thinking titles when you:

* Stream responses, and your users would otherwise see no text while Claude thinks
* Want to show a status line during the reasoning, not the reasoning itself

[Show a summary of the thinking](https://platform.claude.com/docs/en/build-with-claude/thinking#show-a-summary-of-the-thinking) when you want to show the reasoning. Use [progress updates](https://platform.claude.com/docs/en/build-with-claude/thinking/progress-updates) when you want only the notes between tool calls.

Thinking titles are available only on the Messages API. With Managed Agents, follow an agent’s progress with [session events](https://platform.claude.com/docs/en/managed-agents/events-and-streaming).

## What thinking titles do

Titles take the place of the summary in each thinking block, so a request gets titles or summaries, not both. They work on Claude 4 and later models, with [adaptive thinking](https://platform.claude.com/docs/en/build-with-claude/thinking/adaptive) or [extended thinking](https://platform.claude.com/docs/en/build-with-claude/extended-thinking). If a request can’t get titles, such as when it doesn’t stream, the API treats `"titles"` as `"omitted"`.
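
Because the API falls back to `"omitted"` when it can’t produce titles, a check before you send can catch a request that forgot to stream. The following is a minimal sketch, assuming streaming is the only condition you test for; other conditions might also cause the fallback. `effective_display` is a hypothetical helper, not part of any SDK.

```python
from typing import Any, Optional


def effective_display(request: dict[str, Any]) -> Optional[str]:
    """Hypothetical helper: predict the display value the API applies."""
    display = request.get("thinking", {}).get("display")
    # Assumption: a missing stream flag is the only fallback case checked here.
    if display == "titles" and not request.get("stream", False):
        return "omitted"
    return display


thinking = {"type": "adaptive", "display": "titles"}
print(effective_display({"stream": True, "thinking": thinking}))  # titles
print(effective_display({"thinking": thinking}))  # omitted
```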

## Show thinking titles

Stream the request, set `thinking.display` to `"titles"`, and send the beta header.

<CodeGroup>
  ```bash cURL
  # The token comes from ant auth login. A workload or key holder sends its own credential.
  curl https://api.anthropic.com/v1/messages \
    -H "Authorization: Bearer $(ant auth print-credentials --access-token)" \
    -H "anthropic-version: 2026-10-21" \
    -H "anthropic-beta: thinking-display-titles-2026-12-01" \
    -H "content-type: application/json" \
    -d '{
      "model": "claude-opus-5-6",
      "max_tokens": 16000,
      "stream": true,
      "thinking": {
        "type": "adaptive",
        "display": "titles"
      },
      "messages": [
        {
          "role": "user",
          "content": "In five steps, plan a no-downtime move of a 2 TB orders table."
        }
      ]
    }'
  ```

  ```bash CLI
  ant beta:messages create \
    --beta thinking-display-titles-2026-12-01 \
    --model claude-opus-5-6 \
    --max-tokens 16000 \
    --thinking '{type: adaptive, display: titles}' \
    --message '{role: user, content: "In five steps, plan a no-downtime move of a 2 TB orders table."}' \
    --stream
  ```

  ```python Python
  import anthropic

  client = anthropic.Anthropic()

  with client.beta.messages.stream(
      model="claude-opus-5-6",
      max_tokens=16000,
      betas=["thinking-display-titles-2026-12-01"],
      thinking={"type": "adaptive", "display": "titles"},
      messages=[
          {
              "role": "user",
              "content": "In five steps, plan a no-downtime move of a 2 TB orders table.",
          }
      ],
  ) as stream:
      for event in stream:
          match event.type:
              case "thinking":
                  print(event.thinking, end="", flush=True)
              case "text":
                  print(event.text, end="", flush=True)
  ```

  ```typescript TypeScript
  import Anthropic from "@anthropic-ai/sdk";

  const client = new Anthropic();

  const stream = client.beta.messages.stream({
    model: "claude-opus-5-6",
    max_tokens: 16000,
    betas: ["thinking-display-titles-2026-12-01"],
    thinking: { type: "adaptive", display: "titles" },
    messages: [
      { role: "user", content: "In five steps, plan a no-downtime move of a 2 TB orders table." }
    ]
  });

  stream.on("thinking", (title) => process.stdout.write(title));
  stream.on("text", (text) => process.stdout.write(text));
  await stream.done();
  ```

  ```csharp C#
  using Anthropic;
  using Anthropic.Models.Beta.Messages;
  using Model = Anthropic.Models.Messages.Model;

  AnthropicClient client = new();

  var parameters = new MessageCreateParams
  {
      Model = Model.ClaudeOpus5_6,
      MaxTokens = 16000,
      Betas = ["thinking-display-titles-2026-12-01"],
      Thinking = new BetaThinkingConfigAdaptive { Display = Display.Titles },
      Messages = [new BetaUserMessageParam { Content = "In five steps, plan a no-downtime move of a 2 TB orders table." }]
  };

  await foreach (var rawEvent in client.Beta.Messages.CreateStreaming(parameters))
  {
      if (rawEvent.TryPickContentBlockDelta(out var delta))
      {
          if (delta.Delta.TryPickThinking(out var thinkingDelta))
          {
              Console.Write(thinkingDelta.Thinking);
          }
          else if (delta.Delta.TryPickText(out var textDelta))
          {
              Console.Write(textDelta.Text);
          }
      }
  }
  ```

  ```go Go
  package main

  import (
  	"context"
  	"fmt"
  	"log"

  	"github.com/anthropics/anthropic-sdk-go/v2"
  )

  func main() {
  	client := anthropic.NewClient()

  	stream := client.Beta.Messages.NewStreaming(context.TODO(), anthropic.BetaMessageNewParams{
  		Model:     anthropic.ModelClaudeOpus5_6,
  		MaxTokens: 16000,
  		Betas:     []anthropic.AnthropicBeta{"thinking-display-titles-2026-12-01"},
  		Thinking: anthropic.BetaThinkingConfigParamUnion{
  			OfAdaptive: &anthropic.BetaThinkingConfigAdaptiveParam{
  				Display: anthropic.BetaThinkingConfigAdaptiveDisplayTitles,
  			},
  		},
  		Messages: []anthropic.BetaMessageParam{
  			anthropic.NewBetaUserMessage(anthropic.NewBetaTextBlock("In five steps, plan a no-downtime move of a 2 TB orders table.")),
  		},
  	})

  	// Print titles (thinking deltas) and the answer (text deltas) as they arrive.
  	for stream.Next() {
  		if event, ok := stream.Current().AsAny().(anthropic.BetaRawContentBlockDeltaEvent); ok {
  			switch delta := event.Delta.AsAny().(type) {
  			case anthropic.BetaThinkingDelta:
  				fmt.Print(delta.Thinking)
  			case anthropic.BetaTextDelta:
  				fmt.Print(delta.Text)
  			}
  		}
  	}
  	if err := stream.Err(); err != nil {
  		log.Fatal(err)
  	}
  }
  ```

  ```java Java
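  import com.anthropic.client.AnthropicClient;
  import com.anthropic.client.okhttp.AnthropicOkHttpClient;
  import com.anthropic.models.beta.messages.BetaThinkingConfigAdaptive;
  import com.anthropic.models.beta.messages.MessageCreateParams;
  import com.anthropic.models.messages.Model;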

  void main() {
      AnthropicClient client = AnthropicOkHttpClient.fromEnv();

      MessageCreateParams params = MessageCreateParams.builder()
          .model(Model.CLAUDE_OPUS_5_6)
          .maxTokens(16000L)
          .addBeta("thinking-display-titles-2026-12-01")
          .thinking(BetaThinkingConfigAdaptive.builder()
              .display(BetaThinkingConfigAdaptive.Display.TITLES)
              .build())
          .addUserMessage("In five steps, plan a no-downtime move of a 2 TB orders table.")
          .build();

      try (var streamResponse = client.beta().messages().createStreaming(params)) {
          streamResponse.stream()
              .flatMap(event -> event.contentBlockDelta().stream())
              .forEach(event -> {
                  event.delta().thinking().ifPresent(delta -> IO.print(delta.thinking()));
                  event.delta().text().ifPresent(delta -> IO.print(delta.text()));
              });
      }
  }
  ```

  ```php PHP
  <?php

  require_once __DIR__ . '/vendor/autoload.php';

  use Anthropic\Beta\Messages\BetaRawContentBlockDeltaEvent;
  use Anthropic\Beta\Messages\BetaTextDelta;
  use Anthropic\Beta\Messages\BetaThinkingDelta;
  use Anthropic\Client;
  use Anthropic\Messages\Model;

  $client = new Client();

  $stream = $client->beta->messages->createStream(
      model: Model::CLAUDE_OPUS_5_6,
      maxTokens: 16000,
      betas: ['thinking-display-titles-2026-12-01'],
      thinking: ['type' => 'adaptive', 'display' => 'titles'],
      messages: [
          ['role' => 'user', 'content' => 'In five steps, plan a no-downtime move of a 2 TB orders table.']
      ],
  );

  foreach ($stream as $event) {
      if ($event instanceof BetaRawContentBlockDeltaEvent) {
          echo match (true) {
              $event->delta instanceof BetaThinkingDelta => $event->delta->thinking,
              $event->delta instanceof BetaTextDelta => $event->delta->text,
              default => '',
          };
      }
  }
  ```

  ```ruby Ruby
  require "anthropic"

  client = Anthropic::Client.new

  stream = client.beta.messages.stream(
    model: Anthropic::Model::CLAUDE_OPUS_5_6,
    max_tokens: 16000,
    betas: ["thinking-display-titles-2026-12-01"],
    thinking: { type: "adaptive", display: "titles" },
    messages: [
      { role: "user", content: "In five steps, plan a no-downtime move of a 2 TB orders table." }
    ]
  )

  stream.each do |event|
    case event
    when Anthropic::Streaming::ThinkingEvent
      print event.thinking
    when Anthropic::Streaming::TextEvent
      print event.text
    end
  end
  ```

  ```rust Rust
  use std::io::{Write, stdout};

  use anthropic::{
      Client,
      types::{
          beta::{
              AnthropicBeta,
              messages::{
                  BetaContentBlockDelta, BetaMessageParam, BetaMessageStreamEvent,
                  BetaThinkingConfigAdaptive, BetaThinkingDisplayMode, MessageCreateParams,
              },
          },
          messages::Model,
      },
  };

  #[tokio::main]
  async fn main() -> anthropic::Result<()> {
      let client = Client::from_env()?;

      let question =
          BetaMessageParam::user("In five steps, plan a no-downtime move of a 2 TB orders table.");
      let params = MessageCreateParams::builder()
          .model(Model::ClaudeOpus5_6)
          .max_tokens(16_000)
          .messages([question])
          .add_beta(AnthropicBeta::ThinkingDisplayTitles2026_12_01)
          .thinking(BetaThinkingConfigAdaptive::new().display(BetaThinkingDisplayMode::Titles))
          .build();

      let mut stream = client.beta().messages().create_stream(params).await?;
      while let Some(event) = stream.try_next().await? {
          if let BetaMessageStreamEvent::ContentBlockDelta(event) = event {
              match event.delta {
                  BetaContentBlockDelta::Thinking(delta) => print!("{}", delta.thinking),
                  BetaContentBlockDelta::Text(delta) => print!("{}", delta.text),
                  _ => {}
              }
              stdout().flush()?;
          }
      }
      Ok(())
  }
  ```
</CodeGroup>

Each title arrives as its own `thinking_delta` event and ends in a newline. Show the latest title, and skip events whose `thinking` string is empty.

```sse Output wrap
event: content_block_delta
data: {"type":"content_block_delta","index":0,"delta":{"type":"thinking_delta","thinking":"Outlining the provisioning and replication setup step.\n"}}

event: content_block_delta
data: {"type":"content_block_delta","index":0,"delta":{"type":"thinking_delta","thinking":""}}

event: content_block_delta
data: {"type":"content_block_delta","index":0,"delta":{"type":"thinking_delta","thinking":"Outlining the bulk copy and change capture step.\n"}}
```
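
If you read the raw stream without an SDK, you filter these events yourself. The following is a minimal sketch that extracts titles from the output above, assuming each event’s JSON fits on one `data:` line. `iter_titles` is a hypothetical helper, not part of any SDK.

```python
import json
from collections.abc import Iterable, Iterator


def iter_titles(sse_lines: Iterable[str]) -> Iterator[str]:
    """Hypothetical helper: yield each non-empty title from raw SSE lines."""
    for line in sse_lines:
        # Assumption: each event's JSON is on a single "data:" line.
        if not line.startswith("data:"):
            continue
        event = json.loads(line[len("data:"):])
        if event.get("type") != "content_block_delta":
            continue
        delta = event["delta"]
        if delta.get("type") != "thinking_delta":
            continue
        # Drop the trailing newline, then skip empty deltas.
        title = delta["thinking"].rstrip("\n")
        if title:
            yield title


# A raw string keeps \n as a JSON escape instead of a real line break.
SAMPLE = r"""
event: content_block_delta
data: {"type":"content_block_delta","index":0,"delta":{"type":"thinking_delta","thinking":"Outlining the provisioning and replication setup step.\n"}}

event: content_block_delta
data: {"type":"content_block_delta","index":0,"delta":{"type":"thinking_delta","thinking":""}}

event: content_block_delta
data: {"type":"content_block_delta","index":0,"delta":{"type":"thinking_delta","thinking":"Outlining the bulk copy and change capture step.\n"}}
"""

for title in iter_titles(SAMPLE.splitlines()):
    print(title)
```

In an interface, replace the previous title with each new one instead of appending it.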

## Best practices

* **Show your own indicator until a title arrives:** A block can have several titles or none.
* **Don’t treat a pause as a stall:** Titles can stop before the reasoning ends. To keep showing progress, add an [estimated token count](https://platform.claude.com/docs/en/build-with-claude/thinking/reference/blocks#showing-progress) to the same stream.
* **Don’t parse titles:** Their wording, number, and language can change.
* **Send the blocks back unchanged:** They work like any other `thinking` block, under the rules in [Send thinking blocks back](https://platform.claude.com/docs/en/build-with-claude/thinking/reference/blocks#send-thinking-blocks-back).
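
These practices can be sketched as follows. This is a minimal sketch, assuming events arrive as parsed JSON and each block opens with a `content_block_start` event that carries its type. `StatusLine`, `next_turn`, and the indicator text are hypothetical, not part of any SDK.

```python
from typing import Any, Optional

INDICATOR = "Thinking..."  # Hypothetical text to show until a title arrives.


class StatusLine:
    """Hypothetical helper: track the text a status line should show."""

    def __init__(self) -> None:
        self.text: Optional[str] = None

    def handle(self, event: dict[str, Any]) -> Optional[str]:
        if event["type"] == "content_block_start":
            # Assumption: the start event carries the block type.
            # Show the indicator for a thinking block, and hide the line otherwise.
            is_thinking = event["content_block"]["type"] == "thinking"
            self.text = INDICATOR if is_thinking else None
        elif event["type"] == "content_block_delta":
            delta = event["delta"]
            # Display the title as is. An empty delta keeps the current text.
            if delta["type"] == "thinking_delta" and delta["thinking"]:
                self.text = delta["thinking"].rstrip("\n")
        return self.text


def next_turn(
    messages: list[dict[str, Any]], blocks: list[dict[str, Any]], reply: str
) -> list[dict[str, Any]]:
    """Hypothetical helper: send the response's blocks back unchanged."""
    return [
        *messages,
        {"role": "assistant", "content": blocks},
        {"role": "user", "content": reply},
    ]


def thinking_delta(text: str) -> dict[str, Any]:
    """Build a sample thinking_delta event for this demo."""
    return {
        "type": "content_block_delta",
        "delta": {"type": "thinking_delta", "thinking": text},
    }


events = [
    {"type": "content_block_start", "content_block": {"type": "thinking"}},
    thinking_delta("Outlining the bulk copy and change capture step.\n"),
    thinking_delta(""),
    {"type": "content_block_start", "content_block": {"type": "text"}},
]
status = StatusLine()
shown = [status.handle(event) for event in events]
print(shown)
```

The status line has no timeout, so the last title stays visible through a pause until the next block starts.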

## Considerations

* **Cost:** You pay for the full thinking tokens. [Thinking pricing](https://platform.claude.com/docs/en/build-with-claude/thinking/pricing) shows how to measure them.
* **Missing beta header:** Without the beta header, a request that sets `display` to `"titles"` returns a 400 error. To send the header on a cloud platform, see [Beta features on other platforms](https://platform.claude.com/docs/en/api/beta-headers#beta-features-on-other-platforms).
* **Amazon Bedrock:** On the `bedrock-runtime` endpoint, Claude 4.6 and earlier models might reject the header with a 400 error. If so, omit the header and use a display value other than `"titles"`.
* **HIPAA:** Titles aren’t eligible for [HIPAA readiness](https://platform.claude.com/docs/en/manage-claude/api-and-data-retention#hipaa-readiness). If your organization is HIPAA-enabled, any request that sends the titles beta header returns a 400 error. Omit the header, and use a display value other than `"titles"`.
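
The `"titles"` value needs the header, so when you omit the header, use another display value. The following is a minimal sketch of one way to handle the 400 cases above, assuming adaptive thinking and `"omitted"` as the fallback display value. `BadRequest`, `request_options`, `send_with_fallback`, and the `send` callable are hypothetical stand-ins for your own client code.

```python
from collections.abc import Callable
from typing import Any

TITLES_BETA = "thinking-display-titles-2026-12-01"


class BadRequest(Exception):
    """Hypothetical stand-in for your client's 400 error."""


def request_options(use_titles: bool) -> dict[str, Any]:
    """Hypothetical helper: keep the beta header and display value in sync."""
    if use_titles:
        return {
            "betas": [TITLES_BETA],
            "thinking": {"type": "adaptive", "display": "titles"},
        }
    # Assumption: "omitted" is an acceptable fallback for your interface.
    return {"thinking": {"type": "adaptive", "display": "omitted"}}


def send_with_fallback(
    send: Callable[[dict[str, Any]], Any], hipaa_enabled: bool
) -> Any:
    """Hypothetical helper: try titles where allowed, then retry without them."""
    if hipaa_enabled:
        # Never send the header from a HIPAA-enabled organization.
        return send(request_options(use_titles=False))
    try:
        return send(request_options(use_titles=True))
    except BadRequest:
        # The endpoint might have rejected the header, so retry once without it.
        return send(request_options(use_titles=False))


def rejects_header(options: dict[str, Any]) -> str:
    """Simulate an endpoint that rejects the beta header."""
    if "betas" in options:
        raise BadRequest("beta header rejected")
    return options["thinking"]["display"]


print(send_with_fallback(rejects_header, hipaa_enabled=False))  # omitted
```

A 400 error can have other causes. If the error persists without the header, the retry raises it to the caller.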

## Reference

<CardGroup cols={2}>
  <Card title="Thinking configuration" icon="file" href="https://platform.claude.com/docs/en/build-with-claude/thinking/reference/configuration">
    The `thinking` field, what each model does with each value, display defaults, and the limits that apply with thinking.
  </Card>

  <Card title="Thinking blocks" icon="file" href="https://platform.claude.com/docs/en/build-with-claude/thinking/reference/blocks">
    The thinking and redacted thinking blocks in a response, their summaries and signatures, how they stream, and how to send them back.
  </Card>
</CardGroup>

## Availability

Thinking titles are in beta on select models and are eligible for zero data retention, with restrictions for Covered Models.

### API support

* **[Messages API](https://platform.claude.com/docs/en/build-with-claude/working-with-messages)**: Stream the request, and set `thinking.display` to `"titles"`.
* **[Managed Agents](https://platform.claude.com/docs/en/managed-agents/overview)**: Not available. An agent has no `thinking` field, so it has no display setting.

#### Claude API, [Amazon Bedrock](https://platform.claude.com/docs/en/build-with-claude/claude-in-amazon-bedrock), [Claude Platform on AWS](https://platform.claude.com/docs/en/build-with-claude/claude-platform-on-aws), [Claude Models on Google Cloud (Anthropic managed)](https://platform.claude.com/docs/en/build-with-claude/claude-models-on-google-cloud/anthropic-managed), [Claude Models on Google Cloud (Google managed)](https://platform.claude.com/docs/en/build-with-claude/claude-models-on-google-cloud/google-managed), [Microsoft Foundry](https://platform.claude.com/docs/en/build-with-claude/claude-in-microsoft-foundry)

| API | Status | Models |
| ----- | ----- | ----- |
| [Messages API](https://platform.claude.com/docs/en/build-with-claude/working-with-messages) | Beta | [All models](https://platform.claude.com/docs/en/models/overview) |

#### [Amazon Bedrock (bedrock-runtime)](https://platform.claude.com/docs/en/build-with-claude/claude-on-amazon-bedrock-legacy)

| API | Status | Models |
| ----- | ----- | ----- |
| [Messages API](https://platform.claude.com/docs/en/build-with-claude/working-with-messages) | Beta | [Claude Fable 5.2](https://platform.claude.com/docs/en/models/fable-5-2/overview), [Claude Mythos 5.2](https://platform.claude.com/docs/en/models/mythos-5-2/overview), [Claude Fable 5.1](https://platform.claude.com/docs/en/models/fable-5-1/overview), [Claude Mythos 5.1](https://platform.claude.com/docs/en/models/mythos-5-1/overview), [Claude Fable 5](https://platform.claude.com/docs/en/models/fable-5/overview), [Claude Opus 5.6](https://platform.claude.com/docs/en/models/opus-5-6/overview), [Claude Opus 5.5](https://platform.claude.com/docs/en/models/opus-5-5/overview), [Claude Opus 5](https://platform.claude.com/docs/en/models/opus-5/overview), [Claude Opus 4.8](https://platform.claude.com/docs/en/models/opus-4-8/overview), [Claude Opus 4.7](https://platform.claude.com/docs/en/models/opus-4-7/overview), [Claude Sonnet 5.6](https://platform.claude.com/docs/en/models/sonnet-5-6/overview), [Claude Sonnet 5.5](https://platform.claude.com/docs/en/models/sonnet-5-5/overview), [Claude Sonnet 5](https://platform.claude.com/docs/en/models/sonnet-5/overview), [Claude Haiku 5.5](https://platform.claude.com/docs/en/models/haiku-5-5/overview) |
| [Messages API](https://platform.claude.com/docs/en/build-with-claude/working-with-messages) | Beta<sup>1</sup> | [Claude Opus 4.6](https://platform.claude.com/docs/en/models/opus-4-6/overview), [Claude Opus 4.5](https://platform.claude.com/docs/en/models/opus-4-5/overview), [Claude Sonnet 4.6](https://platform.claude.com/docs/en/models/sonnet-4-6/overview), [Claude Haiku 4.5](https://platform.claude.com/docs/en/models/haiku-4-5/overview) |

1. Claude 4.6 and earlier models might reject the beta header with a 400 error.

### Required beta headers

[Beta headers overview](https://platform.claude.com/docs/en/api/beta-headers)

Beta headers let you use experimental features and new model capabilities before they become part of the standard API.

* `thinking-display-titles-2026-12-01`

### Data handling

[Data handling overview](https://platform.claude.com/docs/en/manage-claude/api-and-data-retention#feature-eligibility)

| Item | Zero data retention | HIPAA |
| ----- | ----- | ----- |
| Status | Eligible (restrictions apply to [Covered Models](https://platform.claude.com/docs/en/manage-claude/api-and-data-retention#model-specific-data-retention-requirements)) | Not eligible |
| Details | — | A request from a HIPAA-enabled organization that sends the beta header returns a 400 error. |

Applicable endpoints:

* `/v1/messages` with `display: "titles"`