---
title: Turn off thinking
url: https://platform.claude.com/docs/en/build-with-claude/thinking/turn-off
description: Get an answer with no up-front thinking, on the models that allow it.
featureMetadata:
  status: stable
  zdr:
    eligibility: eligible
    note: Restrictions apply to [Covered Models](https://platform.claude.com/docs/en/manage-claude/api-and-data-retention#model-specific-data-retention-requirements).
  supportedModels:
    - claude-opus-5
    - claude-sonnet-5-5
    - claude-sonnet-5
    - claude-haiku-5-5
    - claude-haiku-4-5-20251001
    - claude-opus-4-8
    - claude-opus-4-7
    - claude-opus-4-6
    - claude-sonnet-4-6
    - claude-opus-4-5-20251101
  supportedPlatforms:
    Claude API:
      availability: stable
      note: Claude Sonnet 5.5 takes `between_tools`, at `high` effort or lower. Claude Haiku 5.5 and Claude Opus 5 take `disabled`, at `high` effort or lower.
    Amazon Bedrock:
      availability: stable
      note: Claude Sonnet 5.5 takes `between_tools`, at `high` effort or lower. Claude Haiku 5.5 and Claude Opus 5 take `disabled`, at `high` effort or lower.
    Amazon Bedrock (bedrock-runtime):
      availability: stable
      note: Claude Sonnet 5.5 takes `between_tools`, at `high` effort or lower. Claude Haiku 5.5 and Claude Opus 5 take `disabled`, at `high` effort or lower.
    Claude Platform on AWS:
      availability: stable
      note: Claude Sonnet 5.5 takes `between_tools`, at `high` effort or lower. Claude Haiku 5.5 and Claude Opus 5 take `disabled`, at `high` effort or lower.
    Claude Models on Google Cloud (Anthropic managed):
      availability: stable
      note: Claude Sonnet 5.5 takes `between_tools`, at `high` effort or lower. Claude Haiku 5.5 and Claude Opus 5 take `disabled`, at `high` effort or lower.
    Claude Models on Google Cloud (Google managed):
      availability: stable
      note: Claude Sonnet 5.5 takes `between_tools`, at `high` effort or lower. Claude Haiku 5.5 and Claude Opus 5 take `disabled`, at `high` effort or lower.
    Microsoft Foundry:
      availability: stable
      note: Claude Sonnet 5.5 takes `between_tools`, at `high` effort or lower. Claude Haiku 5.5 and Claude Opus 5 take `disabled`, at `high` effort or lower.
---

**API support**: Usage differs by product.

* **Messages API**: Set `thinking.type` to the value that the model accepts.
* **Managed Agents**: Not available. Thinking is always on. Use [Effort](https://platform.claude.com/docs/en/build-with-claude/effort) instead.

With thinking turned off, Claude answers a request without reasoning first. This saves time and tokens on short, routine tasks, but it lowers quality on multi-step tasks. Many models don’t allow it, so lowering effort is the better first step.

## When to turn off thinking

Turn off thinking when you:

* Have measured that a short task is still too slow at `low` effort
* Run code that was built and tested with thinking off, until you can retest it with thinking on

If you want faster or cheaper responses, lower [effort](https://platform.claude.com/docs/en/build-with-claude/effort) instead, because Claude can then still think through the occasional hard request. If you only want to hide thinking text from users, set `display` to `"omitted"`, one of the [display values](https://platform.claude.com/docs/en/build-with-claude/thinking/reference/configuration#display-values) in Thinking configuration.

Claude Sonnet 5.6 always thinks. To migrate to it from code that turns off thinking, [start at `low` effort](https://platform.claude.com/docs/en/models/sonnet-5-6/migration-guide#turn-off-up-front-thinking).
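
The three options change different parts of the request body. This minimal sketch puts them side by side. The `build_request` helper and its goal names are hypothetical. Effort goes in `output_config.effort`, and `display` pairs with a `thinking.type` of `"adaptive"`.

```python
import json


def build_request(goal: str, model: str, prompt: str) -> dict:
    """Hypothetical helper: build a Messages API body for one goal."""
    body = {
        "model": model,
        "max_tokens": 1024,
        "messages": [{"role": "user", "content": prompt}],
    }
    if goal == "faster":
        # Effort is set through output_config.effort.
        body["output_config"] = {"effort": "low"}
    elif goal == "hide_thinking":
        # "adaptive" takes a display field.
        body["thinking"] = {"type": "adaptive", "display": "omitted"}
    elif goal == "no_thinking":
        # Works only on models that accept "disabled".
        body["thinking"] = {"type": "disabled"}
    else:
        raise ValueError(f"unknown goal: {goal}")
    return body


for goal in ("faster", "hide_thinking", "no_thinking"):
    request = build_request(goal, "claude-haiku-5-5", "Classify this ticket.")
    print(json.dumps(request))
```

Only the last branch turns off thinking. The first two leave Claude able to think.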

Turning off thinking is available only on the Messages API. With Managed Agents, lower [effort](https://platform.claude.com/docs/en/build-with-claude/effort) on the agent’s model.

## What turning off thinking does

With thinking off, Claude starts its answer or its first tool call right away, and the response has no reasoning blocks. Effort still applies to the text and tool calls.
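
Code that reads the response can group blocks by type instead of relying on their position. This sketch assumes content blocks are plain dictionaries with a `type` field, as in the raw JSON response. The `group_blocks` helper is hypothetical, and the sample blocks are hand-written, not real output.

```python
from collections import defaultdict


def group_blocks(content: list[dict]) -> dict[str, list[dict]]:
    """Hypothetical helper: group content blocks by their type field."""
    groups = defaultdict(list)
    for block in content:
        groups[block["type"]].append(block)
    return dict(groups)


# Hand-written sample: a progress update, some text, and a tool call.
# The tool name and ID are made up for illustration.
sample = [
    {"type": "thinking", "thinking": "Looking up the invoice."},
    {"type": "text", "text": "Checking your March invoice."},
    {"type": "tool_use", "id": "example_id", "name": "get_invoice", "input": {}},
]

groups = group_blocks(sample)
answer = "".join(block["text"] for block in groups.get("text", []))
tool_calls = groups.get("tool_use", [])
print(answer)
print([call["name"] for call in tool_calls])
```

Grouping by type lets the same handler work with `"disabled"`, which returns only text and tool calls, and with `"between_tools"`, which can also return progress updates as thinking blocks.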

Supported models include Claude Sonnet 5.5 and Claude Haiku 5.5. See [Availability](https://platform.claude.com/docs/en/build-with-claude/thinking/turn-off#feature-availability) for the full list.

## Turn off thinking for a request

Set `thinking.type` to the value that your model accepts. Each model accepts at most one of these values. With either value, `thinking` takes no field other than `type`.

| Value | Use when | Trade-off |
| ----- | ----- | ----- |
| `"disabled"` | The model accepts it, as Claude Haiku 5.5 does | Claude doesn’t think at any point in the turn. |
| `"between_tools"` | The model is Claude Sonnet 5.5 | Claude doesn’t think up front. [Progress updates](https://platform.claude.com/docs/en/build-with-claude/thinking/progress-updates) still arrive as thinking blocks. |
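
If your code targets a fixed set of models, a small lookup can pick the value. This minimal sketch covers only the three models whose value this page names. The `OFF_VALUES` table and the `thinking_off` helper are hypothetical, not part of the SDK.

```python
# Hypothetical lookup: model ID to the value that turns off thinking.
OFF_VALUES = {
    "claude-haiku-5-5": "disabled",
    "claude-opus-5": "disabled",
    "claude-sonnet-5-5": "between_tools",
}


def thinking_off(model: str) -> dict:
    """Hypothetical helper: return the thinking object for a model."""
    if model not in OFF_VALUES:
        # Fail locally for any model missing from the lookup.
        raise ValueError(f"no known thinking-off value for {model}")
    # The object holds type only, because no other field is accepted.
    return {"type": OFF_VALUES[model]}


print(thinking_off("claude-sonnet-5-5"))  # {'type': 'between_tools'}
```

A hardcoded table needs an update for each new model. The Models API reports the accepted values at run time.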

<Tabs>
  <Tab title="disabled">
    With `"disabled"`, the response has only text and tool calls.

    <CodeGroup>
      ```bash cURL wrap
      # The token comes from ant auth login. A workload or key holder sends its own credential.
      curl https://api.anthropic.com/v1/messages \
        -H "Authorization: Bearer $(ant auth print-credentials --access-token)" \
        -H "anthropic-version: 2026-10-21" \
        -H "content-type: application/json" \
        -d '{
          "model": "claude-haiku-5-5",
          "max_tokens": 1024,
          "thinking": {"type": "disabled"},
          "messages": [{
            "role": "user",
            "content": "Classify this support ticket as billing, bug, or feature request. Reply with the label only: I was charged twice for my March invoice."
          }]
        }'
      ```

      ```bash CLI
      ant messages create <<'YAML'
      model: claude-haiku-5-5
      max_tokens: 1024
      thinking:
        type: disabled
      messages:
        - role: user
          content: >-
            Classify this support ticket as billing, bug, or feature
            request. Reply with the label only: I was charged twice
            for my March invoice.
      YAML
      ```

      ```python Python
      import anthropic

      client = anthropic.Anthropic()

      prompt = (
          "Classify this support ticket as billing, bug, or feature "
          "request. Reply with the label only: I was charged twice "
          "for my March invoice."
      )

      response = client.messages.create(
          model="claude-haiku-5-5",
          max_tokens=1024,
          thinking={"type": "disabled"},
          messages=[{"role": "user", "content": prompt}],
      )

      for block in response.content:
          if block.type == "text":
              print(block.text)
      ```

      ```typescript TypeScript
      import Anthropic from "@anthropic-ai/sdk";

      const client = new Anthropic();

      const prompt =
        "Classify this support ticket as billing, bug, or feature " +
        "request. Reply with the label only: I was charged twice " +
        "for my March invoice.";

      const response = await client.messages.create({
        model: "claude-haiku-5-5",
        max_tokens: 1024,
        thinking: { type: "disabled" },
        messages: [{ role: "user", content: prompt }]
      });

      for (const block of response.content) {
        if (block.type === "text") {
          console.log(block.text);
        }
      }
      ```

      ```csharp C#
      using System;
      using Anthropic;
      using Anthropic.Models.Messages;

      AnthropicClient client = new();

      var prompt =
          "Classify this support ticket as billing, bug, or feature "
          + "request. Reply with the label only: I was charged twice "
          + "for my March invoice.";

      var response = await client.Messages.Create(new MessageCreateParams
      {
          Model = Model.ClaudeHaiku5_5,
          MaxTokens = 1024,
          Thinking = new ThinkingConfigDisabled(),
          Messages = [new UserMessageParam { Content = prompt }],
      });

      foreach (var block in response.Content)
      {
          if (block.TryPickText(out var text))
          {
              Console.WriteLine(text.Text);
          }
      }
      ```

      ```go Go
      package main

      import (
      	"context"
      	"fmt"
      	"log"

      	"github.com/anthropics/anthropic-sdk-go/v2"
      )

      func main() {
      	client := anthropic.NewClient()

      	prompt := "Classify this support ticket as billing, bug, or feature " +
      		"request. Reply with the label only: I was charged twice " +
      		"for my March invoice."

      	thinkingOff := anthropic.NewThinkingConfigDisabledParam()
      	params := anthropic.MessageNewParams{
      		Model:     anthropic.ModelClaudeHaiku5_5,
      		MaxTokens: 1024,
      		Thinking: anthropic.ThinkingConfigParamUnion{
      			OfDisabled: &thinkingOff,
      		},
      		Messages: []anthropic.MessageParam{
      			anthropic.NewUserMessage(anthropic.NewTextBlock(prompt)),
      		},
      	}
      	response, err := client.Messages.New(context.Background(), params)
      	if err != nil {
      		log.Fatal(err)
      	}

      	for _, block := range response.Content {
      		if text, ok := block.AsAny().(anthropic.TextBlock); ok {
      			fmt.Println(text.Text)
      		}
      	}
      }
      ```

      ```java Java
      import com.anthropic.client.AnthropicClient;
      import com.anthropic.client.okhttp.AnthropicOkHttpClient;
      import com.anthropic.models.messages.*;

      void main() {
          AnthropicClient client = AnthropicOkHttpClient.fromEnv();

          String prompt = "Classify this support ticket as billing, bug, or feature "
              + "request. Reply with the label only: I was charged twice "
              + "for my March invoice.";

          MessageCreateParams params = MessageCreateParams.builder()
              .model(Model.CLAUDE_HAIKU_5_5)
              .maxTokens(1024L)
              .thinking(ThinkingConfigDisabled.builder().build())
              .addUserMessage(prompt)
              .build();

          Message response = client.messages().create(params);

          for (var block : response.content()) {
              block.text().ifPresent(text -> IO.println(text.text()));
          }
      }
      ```

      ```php PHP
      <?php

      require 'vendor/autoload.php';

      use Anthropic\Client;
      use Anthropic\Messages\Model;

      $client = new Client();

      $prompt = 'Classify this support ticket as billing, bug, or feature '
          . 'request. Reply with the label only: I was charged twice '
          . 'for my March invoice.';

      $response = $client->messages->create(
          model: Model::CLAUDE_HAIKU_5_5,
          maxTokens: 1024,
          thinking: ['type' => 'disabled'],
          messages: [['role' => 'user', 'content' => $prompt]],
      );

      foreach ($response->content as $block) {
          if ($block instanceof \Anthropic\Messages\TextBlock) {
              echo $block->text, PHP_EOL;
          }
      }
      ```

      ```ruby Ruby
      require "anthropic"

      client = Anthropic::Client.new

      prompt = "Classify this support ticket as billing, bug, or feature " \
        "request. Reply with the label only: I was charged twice " \
        "for my March invoice."

      response = client.messages.create(
        model: Anthropic::Model::CLAUDE_HAIKU_5_5,
        max_tokens: 1024,
        thinking: {type: :disabled},
        messages: [{role: "user", content: prompt}]
      )

      response.content.each do |block|
        puts block.text if block.is_a?(Anthropic::Models::TextBlock)
      end
      ```

      ```rust Rust
      let client = Client::from_env()?;

      let prompt = "Classify this support ticket as billing, bug, or feature \
          request. Reply with the label only: I was charged twice \
          for my March invoice.";

      let params = MessageCreateParams::builder()
          .model(Model::ClaudeHaiku5_5)
          .max_tokens(1024)
          .messages([MessageParam::user(prompt)])
          .thinking(ThinkingConfigDisabled::new())
          .build();
      let response = client.messages().create(params).await?;

      // text() joins the text blocks and skips the other block types
      println!("{}", response.text());
      ```
    </CodeGroup>

    ```text Output wrap
    Billing
    ```
  </Tab>

  <Tab title="between_tools">
    With `"between_tools"`, a request with no tools returns only text.

    <CodeGroup>
      ```bash cURL wrap
      curl https://api.anthropic.com/v1/messages \
        -H "Authorization: Bearer $(ant auth print-credentials --access-token)" \
        -H "anthropic-version: 2026-10-21" \
        -H "content-type: application/json" \
        -d '{
          "model": "claude-sonnet-5-5",
          "max_tokens": 1024,
          "thinking": {"type": "between_tools"},
          "messages": [{
            "role": "user",
            "content": "Classify this support ticket as billing, bug, or feature request. Reply with the label only: I was charged twice for my March invoice."
          }]
        }'
      ```

      ```bash CLI
      ant messages create <<'YAML'
      model: claude-sonnet-5-5
      max_tokens: 1024
      thinking:
        type: between_tools
      messages:
        - role: user
          content: >-
            Classify this support ticket as billing, bug, or feature
            request. Reply with the label only: I was charged twice
            for my March invoice.
      YAML
      ```

      ```python Python
      import anthropic

      client = anthropic.Anthropic()

      prompt = (
          "Classify this support ticket as billing, bug, or feature "
          "request. Reply with the label only: I was charged twice "
          "for my March invoice."
      )

      response = client.messages.create(
          model="claude-sonnet-5-5",
          max_tokens=1024,
          thinking={"type": "between_tools"},
          messages=[{"role": "user", "content": prompt}],
      )

      for block in response.content:
          if block.type == "text":
              print(block.text)
      ```

      ```typescript TypeScript
      import Anthropic from "@anthropic-ai/sdk";

      const client = new Anthropic();

      const prompt =
        "Classify this support ticket as billing, bug, or feature " +
        "request. Reply with the label only: I was charged twice " +
        "for my March invoice.";

      const response = await client.messages.create({
        model: "claude-sonnet-5-5",
        max_tokens: 1024,
        thinking: { type: "between_tools" },
        messages: [{ role: "user", content: prompt }]
      });

      for (const block of response.content) {
        if (block.type === "text") {
          console.log(block.text);
        }
      }
      ```

      ```csharp C#
      using System;
      using Anthropic;
      using Anthropic.Models.Messages;

      AnthropicClient client = new();

      var prompt =
          "Classify this support ticket as billing, bug, or feature "
          + "request. Reply with the label only: I was charged twice "
          + "for my March invoice.";

      var response = await client.Messages.Create(new MessageCreateParams
      {
          Model = Model.ClaudeSonnet5_5,
          MaxTokens = 1024,
          Thinking = new ThinkingConfigBetweenTools(),
          Messages = [new UserMessageParam { Content = prompt }],
      });

      foreach (var block in response.Content)
      {
          if (block.TryPickText(out var text))
          {
              Console.WriteLine(text.Text);
          }
      }
      ```

      ```go Go
      package main

      import (
      	"context"
      	"fmt"
      	"log"

      	"github.com/anthropics/anthropic-sdk-go/v2"
      )

      func main() {
      	client := anthropic.NewClient()

      	prompt := "Classify this support ticket as billing, bug, or feature " +
      		"request. Reply with the label only: I was charged twice " +
      		"for my March invoice."

      	thinkingOff := anthropic.NewThinkingConfigBetweenToolsParam()
      	params := anthropic.MessageNewParams{
      		Model:     anthropic.ModelClaudeSonnet5_5,
      		MaxTokens: 1024,
      		Thinking: anthropic.ThinkingConfigParamUnion{
      			OfBetweenTools: &thinkingOff,
      		},
      		Messages: []anthropic.MessageParam{
      			anthropic.NewUserMessage(anthropic.NewTextBlock(prompt)),
      		},
      	}
      	response, err := client.Messages.New(context.Background(), params)
      	if err != nil {
      		log.Fatal(err)
      	}

      	for _, block := range response.Content {
      		if text, ok := block.AsAny().(anthropic.TextBlock); ok {
      			fmt.Println(text.Text)
      		}
      	}
      }
      ```

      ```java Java
      import com.anthropic.client.AnthropicClient;
      import com.anthropic.client.okhttp.AnthropicOkHttpClient;
      import com.anthropic.models.messages.*;

      void main() {
          AnthropicClient client = AnthropicOkHttpClient.fromEnv();

          String prompt = "Classify this support ticket as billing, bug, or feature "
              + "request. Reply with the label only: I was charged twice "
              + "for my March invoice.";

          MessageCreateParams params = MessageCreateParams.builder()
              .model(Model.CLAUDE_SONNET_5_5)
              .maxTokens(1024L)
              .thinking(ThinkingConfigBetweenTools.builder().build())
              .addUserMessage(prompt)
              .build();

          Message response = client.messages().create(params);

          for (var block : response.content()) {
              block.text().ifPresent(text -> IO.println(text.text()));
          }
      }
      ```

      ```php PHP
      <?php

      require 'vendor/autoload.php';

      use Anthropic\Client;
      use Anthropic\Messages\Model;

      $client = new Client();

      $prompt = 'Classify this support ticket as billing, bug, or feature '
          . 'request. Reply with the label only: I was charged twice '
          . 'for my March invoice.';

      $response = $client->messages->create(
          model: Model::CLAUDE_SONNET_5_5,
          maxTokens: 1024,
          thinking: ['type' => 'between_tools'],
          messages: [['role' => 'user', 'content' => $prompt]],
      );

      foreach ($response->content as $block) {
          if ($block instanceof \Anthropic\Messages\TextBlock) {
              echo $block->text, PHP_EOL;
          }
      }
      ```

      ```ruby Ruby
      require "anthropic"

      client = Anthropic::Client.new

      prompt = "Classify this support ticket as billing, bug, or feature " \
        "request. Reply with the label only: I was charged twice " \
        "for my March invoice."

      response = client.messages.create(
        model: Anthropic::Model::CLAUDE_SONNET_5_5,
        max_tokens: 1024,
        thinking: {type: :between_tools},
        messages: [{role: "user", content: prompt}]
      )

      response.content.each do |block|
        puts block.text if block.is_a?(Anthropic::Models::TextBlock)
      end
      ```

      ```rust Rust
      let client = Client::from_env()?;

      let prompt = "Classify this support ticket as billing, bug, or feature \
          request. Reply with the label only: I was charged twice \
          for my March invoice.";

      let params = MessageCreateParams::builder()
          .model(Model::ClaudeSonnet5_5)
          .max_tokens(1024)
          .messages([MessageParam::user(prompt)])
          .thinking(ThinkingConfigBetweenTools::new())
          .build();
      let response = client.messages().create(params).await?;

      // text() joins the text blocks and skips the other block types
      println!("{}", response.text());
      ```
    </CodeGroup>

    ```text Output wrap
    billing
    ```
  </Tab>
</Tabs>

## Check which value a model accepts

Read `capabilities.thinking.types` from the [Models API](https://platform.claude.com/docs/en/models/overview#using-the-models-api) before you send a request. If you send a value whose `supported` field is `false`, the request returns a 400 error.

<CodeGroup>
  ```bash cURL
  curl https://api.anthropic.com/v1/models/claude-haiku-5-5 \
    -H "Authorization: Bearer $(ant auth print-credentials --access-token)" \
    -H "anthropic-version: 2026-10-21"
  ```

  ```bash CLI
  ant models retrieve --model-id claude-haiku-5-5
  ```

  ```python Python
  import anthropic

  client = anthropic.Anthropic()

  model = client.models.retrieve("claude-haiku-5-5")

  if model.capabilities:
      types = model.capabilities.thinking.types
      print("disabled:", types.disabled.supported)
      print("between_tools:", types.between_tools.supported)
  ```

  ```typescript TypeScript
  import Anthropic from "@anthropic-ai/sdk";

  const client = new Anthropic();

  const model = await client.models.retrieve("claude-haiku-5-5");

  if (model.capabilities) {
    const types = model.capabilities.thinking.types;
    console.log("disabled:", types.disabled.supported);
    console.log("between_tools:", types.between_tools.supported);
  }
  ```

  ```csharp C#
  using System;
  using Anthropic;

  AnthropicClient client = new();

  var model = await client.Models.Retrieve("claude-haiku-5-5");

  if (model.Capabilities is { } capabilities)
  {
      var types = capabilities.Thinking.Types;
      Console.WriteLine($"disabled: {types.Disabled.Supported}");
      Console.WriteLine($"between_tools: {types.BetweenTools.Supported}");
  }
  ```

  ```go Go
  package main

  import (
  	"context"
  	"fmt"
  	"log"

  	"github.com/anthropics/anthropic-sdk-go/v2"
  )

  func main() {
  	client := anthropic.NewClient()

  	ctx := context.Background()
  	model, err := client.Models.Get(
  		ctx, string(anthropic.ModelClaudeHaiku5_5), anthropic.ModelGetParams{},
  	)
  	if err != nil {
  		log.Fatal(err)
  	}

  	types := model.Capabilities.Thinking.Types
  	fmt.Println("disabled:", types.Disabled.Supported)
  	fmt.Println("between_tools:", types.BetweenTools.Supported)
  }
  ```

  ```java Java
  import com.anthropic.client.AnthropicClient;
  import com.anthropic.client.okhttp.AnthropicOkHttpClient;
  import com.anthropic.models.models.ModelInfo;

  void main() {
      AnthropicClient client = AnthropicOkHttpClient.fromEnv();

      ModelInfo model = client.models().retrieve("claude-haiku-5-5");

      model.capabilities().ifPresent(capabilities -> {
          var types = capabilities.thinking().types();
          IO.println("disabled: " + types.disabled().supported());
          IO.println("between_tools: " + types.betweenTools().supported());
      });
  }
  ```

  ```php PHP
  <?php

  require 'vendor/autoload.php';

  use Anthropic\Client;

  $client = new Client();

  $model = $client->models->retrieve('claude-haiku-5-5');

  if ($model->capabilities !== null) {
      $types = $model->capabilities->thinking->types;
      echo 'disabled: ', json_encode($types->disabled->supported), PHP_EOL;
      echo 'between_tools: ',
          json_encode($types->betweenTools->supported), PHP_EOL;
  }
  ```

  ```ruby Ruby
  require "anthropic"

  client = Anthropic::Client.new

  model = client.models.retrieve("claude-haiku-5-5")

  if (capabilities = model.capabilities)
    types = capabilities.thinking.types
    puts "disabled: #{types.disabled.supported}"
    puts "between_tools: #{types.between_tools.supported}"
  end
  ```

  ```rust Rust
  let client = Client::from_env()?;

  let model = client.models().retrieve("claude-haiku-5-5").await?;

  if let Some(capabilities) = model.capabilities {
      let types = capabilities.thinking.types;
      let disabled = types.disabled.is_some_and(|support| support.supported);
      let between_tools = types.between_tools.is_some_and(|support| support.supported);
      println!("disabled: {disabled}");
      println!("between_tools: {between_tools}");
  }
  ```
</CodeGroup>
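
You can use the result to choose request fields, and fall back to `low` effort when the model accepts neither value. This sketch works on the model object as parsed JSON. The `fast_path_fields` helper is hypothetical, the sample objects are hand-written, and `output_config.effort` is the location for the effort setting.

```python
def fast_path_fields(model_info: dict) -> dict:
    """Hypothetical helper: pick request fields from a parsed model object."""
    capabilities = model_info.get("capabilities") or {}
    types = (capabilities.get("thinking") or {}).get("types") or {}
    for value in ("disabled", "between_tools"):
        # Treat a missing or null entry as unsupported.
        if (types.get(value) or {}).get("supported"):
            return {"thinking": {"type": value}}
    # Neither value is accepted, so lower effort instead.
    # Effort is set through output_config.effort.
    return {"output_config": {"effort": "low"}}


# Hand-written samples, trimmed to the fields that the helper reads.
accepts_disabled = {
    "capabilities": {
        "thinking": {
            "types": {
                "disabled": {"supported": True},
                "between_tools": {"supported": False},
            }
        }
    }
}
no_capabilities = {"capabilities": None}

print(fast_path_fields(accepts_disabled))  # {'thinking': {'type': 'disabled'}}
print(fast_path_fields(no_capabilities))  # {'output_config': {'effort': 'low'}}
```

Merge the returned fields into the request body. Looking up each model once and reusing the result avoids an extra call per request.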

## Considerations

* **Quality:** With thinking off, Claude can skip a tool call that it needs, or write a tool call as plain text. See [Turn off thinking troubleshooting](https://platform.claude.com/docs/en/build-with-claude/thinking/turn-off/troubleshooting) for fixes.
* **Effort limit:** Several models let you turn off thinking only at `high` effort or lower, and on those models effort can’t change partway through a conversation. [Thinking types by model](https://platform.claude.com/docs/en/build-with-claude/thinking/reference/configuration#thinking-types-by-model), in Thinking configuration, lists them.
* **Timing:** Change `thinking.type` between turns, not during a tool loop. A change also causes cache misses on cached messages, and [blocks kept from earlier turns](https://platform.claude.com/docs/en/build-with-claude/thinking/reference/context-and-caching#blocks-kept-by-model) are still billed as input.
* **Conflicts:** [Thinking block clearing](https://platform.claude.com/docs/en/build-with-claude/context-editing#thinking-block-clearing) and the `block_binding` field of [preserved thinking](https://platform.claude.com/docs/en/build-with-claude/preserved-thinking/prefix-checks#preserved-thinking-controls) return a 400 error with thinking off.
* **Portability:** Code that turns off thinking fails on a model that always thinks. Low effort works on both.

## More on turning off thinking

<CardGroup cols={2}>
  <Card title="Troubleshooting" icon="tool" href="https://platform.claude.com/docs/en/build-with-claude/thinking/turn-off/troubleshooting">
    Fix errors about `"disabled"` and `"between_tools"`, and output problems when thinking is off.
  </Card>
</CardGroup>

## Availability

Turning off thinking is available on select models. It is eligible for zero data retention and HIPAA readiness.

### API support

* **[Messages API](https://platform.claude.com/docs/en/build-with-claude/working-with-messages)**: Set `thinking.type` to the value that the model accepts.
* **[Managed Agents](https://platform.claude.com/docs/en/managed-agents/overview)**: Not available. Thinking is always on. Use [Effort](https://platform.claude.com/docs/en/build-with-claude/effort) instead.

#### Claude API, [Amazon Bedrock (bedrock-runtime)](https://platform.claude.com/docs/en/build-with-claude/claude-on-amazon-bedrock-legacy), [Claude Platform on AWS](https://platform.claude.com/docs/en/build-with-claude/claude-platform-on-aws), [Claude Models on Google Cloud (Anthropic managed)](https://platform.claude.com/docs/en/build-with-claude/claude-models-on-google-cloud/anthropic-managed), [Claude Models on Google Cloud (Google managed)](https://platform.claude.com/docs/en/build-with-claude/claude-models-on-google-cloud/google-managed), [Microsoft Foundry (hosted on Anthropic)](https://platform.claude.com/docs/en/build-with-claude/claude-in-microsoft-foundry)

| API | Status | Models |
| ----- | ----- | ----- |
| [Messages API](https://platform.claude.com/docs/en/build-with-claude/working-with-messages) | Available<sup>1</sup> | [Claude Opus 5](https://platform.claude.com/docs/en/models/opus-5/overview), [Claude Haiku 5.5](https://platform.claude.com/docs/en/models/haiku-5-5/overview) |
| [Messages API](https://platform.claude.com/docs/en/build-with-claude/working-with-messages) | Available | [Claude Opus 4.8](https://platform.claude.com/docs/en/models/opus-4-8/overview), [Claude Opus 4.7](https://platform.claude.com/docs/en/models/opus-4-7/overview), [Claude Opus 4.6](https://platform.claude.com/docs/en/models/opus-4-6/overview), [Claude Opus 4.5](https://platform.claude.com/docs/en/models/opus-4-5/overview), [Claude Sonnet 5](https://platform.claude.com/docs/en/models/sonnet-5/overview), [Claude Sonnet 4.6](https://platform.claude.com/docs/en/models/sonnet-4-6/overview), [Claude Haiku 4.5](https://platform.claude.com/docs/en/models/haiku-4-5/overview) |
| [Messages API](https://platform.claude.com/docs/en/build-with-claude/working-with-messages) | Available<sup>2</sup> | [Claude Sonnet 5.5](https://platform.claude.com/docs/en/models/sonnet-5-5/overview) |

1. Claude Haiku 5.5 and Claude Opus 5 take `disabled`, at `high` effort or lower.
2. Claude Sonnet 5.5 takes `between_tools`, at `high` effort or lower.

#### [Amazon Bedrock](https://platform.claude.com/docs/en/build-with-claude/claude-in-amazon-bedrock)

| API | Status | Models |
| ----- | ----- | ----- |
| [Messages API](https://platform.claude.com/docs/en/build-with-claude/working-with-messages) | Available<sup>1</sup> | Claude Opus 5, Claude Haiku 5.5 |
| [Messages API](https://platform.claude.com/docs/en/build-with-claude/working-with-messages) | Available | Claude Opus 4.8, Claude Opus 4.7, Claude Sonnet 5, Claude Haiku 4.5 |
| [Messages API](https://platform.claude.com/docs/en/build-with-claude/working-with-messages) | Available<sup>2</sup> | Claude Sonnet 5.5 |

1. Claude Haiku 5.5 and Claude Opus 5 take `disabled`, at `high` effort or lower.
2. Claude Sonnet 5.5 takes `between_tools`, at `high` effort or lower.

#### [Microsoft Foundry (hosted on Azure)](https://platform.claude.com/docs/en/build-with-claude/claude-in-microsoft-foundry)

| API | Status | Models |
| ----- | ----- | ----- |
| [Messages API](https://platform.claude.com/docs/en/build-with-claude/working-with-messages) | Available<sup>1</sup> | Claude Opus 5, Claude Haiku 5.5 |
| [Messages API](https://platform.claude.com/docs/en/build-with-claude/working-with-messages) | Available | Claude Opus 4.8, Claude Sonnet 5, Claude Haiku 4.5 |
| [Messages API](https://platform.claude.com/docs/en/build-with-claude/working-with-messages) | Available<sup>2</sup> | Claude Sonnet 5.5 |

1. Claude Haiku 5.5 and Claude Opus 5 take `disabled`, at `high` effort or lower.
2. Claude Sonnet 5.5 takes `between_tools`, at `high` effort or lower.

### Data handling

[Data handling overview](https://platform.claude.com/docs/en/manage-claude/api-and-data-retention#feature-eligibility)

| Item | Zero data retention | HIPAA |
| ----- | ----- | ----- |
| Status | Eligible (restrictions apply to [Covered Models](https://platform.claude.com/docs/en/manage-claude/api-and-data-retention#model-specific-data-retention-requirements)) | Eligible |
| Details | — | Thinking titles aren’t HIPAA eligible. A request from a HIPAA-enabled organization that sends the `thinking-display-titles-2026-12-01` beta header returns a 400 error. |

Applicable endpoints:

* `/v1/messages` with `thinking`