---
title: Build an agent that thinks across tool calls
url: https://platform.claude.com/docs/en/build-with-claude/thinking/examples/think-with-tools-across-turns
description: Build a small inventory agent that reasons between tool calls and keeps its reasoning from one turn to the next.
featureMetadata:
  status: stable
  zdr:
    eligibility: eligible
    note: Restrictions apply to [Covered Models](https://platform.claude.com/docs/en/manage-claude/api-and-data-retention#model-specific-data-retention-requirements).
  supportedModels:
    - claude-fable-5-2
    - claude-mythos-5-2
    - claude-fable-5-1
    - claude-mythos-5-1
    - claude-fable-5
    - claude-mythos-5
    - claude-mythos-preview
    - claude-opus-5-6
    - claude-opus-5-5
    - claude-opus-5
    - claude-sonnet-5-6
    - claude-sonnet-5-5
    - claude-sonnet-5
    - claude-haiku-5-5
    - claude-haiku-4-5-20251001
    - claude-opus-4-8
    - claude-opus-4-7
    - claude-opus-4-6
    - claude-sonnet-4-6
    - claude-opus-4-5-20251101
  supportedPlatforms:
    Claude API: stable
    Amazon Bedrock: stable
    Amazon Bedrock (bedrock-runtime): stable
    Claude Platform on AWS: stable
    Claude Models on Google Cloud (Anthropic managed): stable
    Claude Models on Google Cloud (Google managed): stable
    Microsoft Foundry: stable
---

In this tutorial, you build an agent that answers questions about a shop’s stock by looking up records with one tool. Along the way, you see where [thinking](https://platform.claude.com/docs/en/build-with-claude/thinking) shows up in a tool loop, what to send back, and what it costs. The records are made up, and the thinking and answer text in each output is illustrative, so your wording can differ.

## Prerequisites

* The [SDK](https://platform.claude.com/docs/en/cli-sdks-libraries/overview) for your language
* A credential for the Claude API, from [Authentication](https://platform.claude.com/docs/en/manage-claude/authentication)

## Ask a question with a tool available

Define a `get_record` tool and send a question with adaptive thinking turned on. Set `display` to `"summarized"` so that thinking blocks contain text to print. The system prompt asks Claude to reflect on each tool result and plan its next step before it acts.
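
To see why `display` matters for printing, here is a minimal offline sketch. It assumes that a thinking block can arrive with an empty `thinking` string when no summary is returned. The two blocks, their `signature` values, and the `thinking_lines` helper are hypothetical stand-ins, not API output.

```python
# Hypothetical blocks written by hand. The signature values are placeholders.
with_summary = {
    "type": "thinking",
    "thinking": "Check the stock first.",
    "signature": "sig-a",
}
# Assumption: a block without a summary has an empty "thinking" string.
without_summary = {"type": "thinking", "thinking": "", "signature": "sig-b"}


def thinking_lines(content: list) -> list:
    """Hypothetical helper: format the thinking blocks that have text."""
    return [
        f"[thinking] {block['thinking']}"
        for block in content
        if block["type"] == "thinking" and block["thinking"]
    ]


for line in thinking_lines([with_summary, without_summary]):
    print(line)
# Prints one line: [thinking] Check the stock first.
```

The SDK programs on this page make the same empty-text check before they print a thinking block. The full request follows.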

<CodeGroup>
  ```bash cURL wrap
  # The token comes from ant auth login. A workload or key holder sends its own credential.
  curl https://api.anthropic.com/v1/messages \
    -H "Authorization: Bearer $(ant auth print-credentials --access-token)" \
    -H "anthropic-version: 2026-10-21" \
    -H "content-type: application/json" \
    -d '{
      "model": "claude-opus-5-6",
      "max_tokens": 16000,
      "thinking": {"type": "adaptive", "display": "summarized"},
      "system": "After each tool result, reflect on what it shows and plan your next step before you act.",
      "tools": [{
        "name": "get_record",
        "description": "Get a product or supplier record by ID.",
        "input_schema": {
          "type": "object",
          "properties": {"id": {"type": "string"}},
          "required": ["id"]
        }
      }],
      "messages": [
        {"role": "user", "content": "Will product MUG-7 sell out before a reorder lands?"}
      ]
    }'
  ```

  ```bash CLI wrap
  ant messages create <<'YAML'
  model: claude-opus-5-6
  max_tokens: 16000
  thinking:
    type: adaptive
    display: summarized
  system: >-
    After each tool result, reflect on what it shows and
    plan your next step before you act.
  tools:
    - name: get_record
      description: Get a product or supplier record by ID.
      input_schema:
        type: object
        properties:
          id: {type: string}
        required: [id]
  messages:
    - role: user
      content: Will product MUG-7 sell out before a reorder lands?
  YAML
  ```

  ```python Python
  import anthropic
  from anthropic.types import Message, MessageParam, ToolParam

  client = anthropic.Anthropic()

  get_record: ToolParam = {
      "name": "get_record",
      "description": "Get a product or supplier record by ID.",
      "input_schema": {
          "type": "object",
          "properties": {"id": {"type": "string"}},
          "required": ["id"],
      },
  }

  SYSTEM = (
      "After each tool result, reflect on what it shows and "
      "plan your next step before you act."
  )

  messages: list[MessageParam] = []


  def send() -> Message:
      response = client.messages.create(
          model="claude-opus-5-6",
          max_tokens=16000,
          thinking={"type": "adaptive", "display": "summarized"},
          system=SYSTEM,
          tools=[get_record],
          messages=messages,
      )
      for block in response.content:
          match block.type:
              case "thinking" if block.thinking:
                  print(f"[thinking] {block.thinking}")
              case "tool_use":
                  print(f"[tool_use] {block.input['id']}")
              case "text":
                  print(f"[text] {block.text}")
      return response


  def ask(question: str) -> None:
      print(f"> {question}")
      messages.append({"role": "user", "content": question})
      send()


  ask("Will product MUG-7 sell out before a reorder lands?")
  ```

  ```typescript TypeScript
  import Anthropic from "@anthropic-ai/sdk";

  const client = new Anthropic();

  const getRecord: Anthropic.Tool = {
    name: "get_record",
    description: "Get a product or supplier record by ID.",
    input_schema: {
      type: "object",
      properties: { id: { type: "string" } },
      required: ["id"]
    }
  };

  const system =
    "After each tool result, reflect on what it shows and " +
    "plan your next step before you act.";

  const messages: Anthropic.MessageParam[] = [];

  async function send(): Promise<Anthropic.Message> {
    const response = await client.messages.create({
      model: "claude-opus-5-6",
      max_tokens: 16000,
      thinking: { type: "adaptive", display: "summarized" },
      system,
      tools: [getRecord],
      messages
    });
    for (const block of response.content) {
      switch (block.type) {
        case "thinking":
          if (block.thinking) {
            console.log(`[thinking] ${block.thinking}`);
          }
          break;
        case "tool_use":
          console.log(`[tool_use] ${(block.input as { id: string }).id}`);
          break;
        case "text":
          console.log(`[text] ${block.text}`);
          break;
      }
    }
    return response;
  }

  async function ask(question: string): Promise<void> {
    console.log(`> ${question}`);
    messages.push({ role: "user", content: question });
    await send();
  }

  await ask("Will product MUG-7 sell out before a reorder lands?");
  ```

  ```csharp C#
  using System.Text.Json;
  using Anthropic;
  using Anthropic.Models.Messages;

  AnthropicClient client = new();

  var getRecord = new Tool
  {
      Name = "get_record",
      Description = "Get a product or supplier record by ID.",
      InputSchema = new InputSchema
      {
          Properties = new Dictionary<string, JsonElement>
          {
              ["id"] = JsonSerializer.SerializeToElement(
                  new { type = "string" }),
          },
          Required = ["id"],
      },
  };

  const string SystemPrompt =
      "After each tool result, reflect on what it shows and "
      + "plan your next step before you act.";

  List<MessageParam> messages = [];

  async Task<Message> Send()
  {
      var response = await client.Messages.Create(new MessageCreateParams
      {
          Model = Model.ClaudeOpus5_6,
          MaxTokens = 16000,
          Thinking = new ThinkingConfigAdaptive
          {
              Display = Display.Summarized,
          },
          System = SystemPrompt,
          Tools = [getRecord],
          Messages = messages,
      });
      foreach (var block in response.Content)
      {
          if (block.TryPickThinking(out var thinking)
              && thinking.Thinking != "")
              Console.WriteLine($"[thinking] {thinking.Thinking}");
          else if (block.TryPickToolUse(out var toolUse))
              Console.WriteLine($"[tool_use] {toolUse.Input["id"]}");
          else if (block.TryPickText(out var text))
              Console.WriteLine($"[text] {text.Text}");
      }
      return response;
  }

  async Task Ask(string question)
  {
      Console.WriteLine($"> {question}");
      messages.Add(new UserMessageParam { Content = question });
      await Send();
  }

  await Ask("Will product MUG-7 sell out before a reorder lands?");
  ```

  ```go Go
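  package main

  import (
  	"context"
  	"encoding/json"
  	"fmt"
  	"log"

  	"github.com/anthropics/anthropic-sdk-go/v2"
  )

  var client = anthropic.NewClient()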

  var getRecord = anthropic.ToolParam{
  	Name: "get_record",
  	Description: anthropic.String(
  		"Get a product or supplier record by ID.",
  	),
  	InputSchema: anthropic.ToolInputSchemaParam{
  		Properties: map[string]any{
  			"id": map[string]any{"type": "string"},
  		},
  		Required: []string{"id"},
  	},
  }

  const systemPrompt = "After each tool result, reflect on what it shows " +
  	"and plan your next step before you act."

  var messages []anthropic.MessageParam

  func recordID(toolUse anthropic.ToolUseBlock) string {
  	var input struct {
  		ID string `json:"id"`
  	}
  	if err := json.Unmarshal(toolUse.Input, &input); err != nil {
  		log.Fatal(err)
  	}
  	return input.ID
  }

  func send() *anthropic.Message {
  	ctx := context.Background()
  	adaptive := &anthropic.ThinkingConfigAdaptiveParam{
  		Display: anthropic.ThinkingConfigAdaptiveDisplaySummarized,
  	}
  	response, err := client.Messages.New(ctx, anthropic.MessageNewParams{
  		Model:     anthropic.ModelClaudeOpus5_6,
  		MaxTokens: 16000,
  		Thinking: anthropic.ThinkingConfigParamUnion{
  			OfAdaptive: adaptive,
  		},
  		System:   []anthropic.TextBlockParam{{Text: systemPrompt}},
  		Tools:    []anthropic.ToolUnionParam{{OfTool: &getRecord}},
  		Messages: messages,
  	})
  	if err != nil {
  		log.Fatal(err)
  	}
  	for _, block := range response.Content {
  		switch block := block.AsAny().(type) {
  		case anthropic.ThinkingBlock:
  			if block.Thinking != "" {
  				fmt.Println("[thinking]", block.Thinking)
  			}
  		case anthropic.ToolUseBlock:
  			fmt.Println("[tool_use]", recordID(block))
  		case anthropic.TextBlock:
  			fmt.Println("[text]", block.Text)
  		}
  	}
  	return response
  }

  func ask(question string) {
  	fmt.Println(">", question)
  	messages = append(
  		messages,
  		anthropic.NewUserMessage(anthropic.NewTextBlock(question)),
  	)
  	send()
  }

  func main() {
  	ask("Will product MUG-7 sell out before a reorder lands?")
  }
  ```

  ```java Java
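  // A compact source file: IO.println and void main() need Java 25 or later
  import com.anthropic.client.AnthropicClient;
  import com.anthropic.client.okhttp.AnthropicOkHttpClient;
  import com.anthropic.core.JsonValue;
  import com.anthropic.models.messages.Message;
  import com.anthropic.models.messages.MessageCreateParams;
  import com.anthropic.models.messages.Model;
  import com.anthropic.models.messages.ThinkingConfigAdaptive;
  import com.anthropic.models.messages.Tool;
  import com.anthropic.models.messages.ToolUseBlock;
  import java.util.List;
  import java.util.Map;

  final AnthropicClient client = AnthropicOkHttpClient.fromEnv();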

  final Tool getRecord = Tool.builder()
      .name("get_record")
      .description("Get a product or supplier record by ID.")
      .inputSchema(Tool.InputSchema.builder()
          .properties(
              JsonValue.from(Map.of("id", Map.of("type", "string"))))
          .required(List.of("id"))
          .build())
      .build();

  // The builder holds the messages of the conversation
  final MessageCreateParams.Builder params = MessageCreateParams.builder()
      .model(Model.CLAUDE_OPUS_5_6)
      .maxTokens(16000L)
      .thinking(ThinkingConfigAdaptive.builder()
          .display(ThinkingConfigAdaptive.Display.SUMMARIZED)
          .build())
      .system("After each tool result, reflect on what it shows and "
          + "plan your next step before you act.")
      .addTool(getRecord);

  String recordId(ToolUseBlock toolUse) {
      return String.valueOf(toolUse._input().convert(Map.class).get("id"));
  }

  Message send() {
      Message response = client.messages().create(params.build());
      for (var block : response.content()) {
          block.thinking()
              .filter(thinking -> !thinking.thinking().isEmpty())
              .ifPresent(thinking ->
                  IO.println("[thinking] " + thinking.thinking()));
          block.toolUse()
              .ifPresent(call -> IO.println("[tool_use] " + recordId(call)));
          block.text()
              .ifPresent(text -> IO.println("[text] " + text.text()));
      }
      return response;
  }

  void ask(String question) {
      IO.println("> " + question);
      params.addUserMessage(question);
      send();
  }

  void main() {
      ask("Will product MUG-7 sell out before a reorder lands?");
  }
  ```

  ```php PHP
  $client = new Client();

  const GET_RECORD = [
      'name' => 'get_record',
      'description' => 'Get a product or supplier record by ID.',
      'inputSchema' => [
          'type' => 'object',
          'properties' => ['id' => ['type' => 'string']],
          'required' => ['id'],
      ],
  ];

  const SYSTEM = 'After each tool result, reflect on what it shows and '
      . 'plan your next step before you act.';

  $messages = [];

  /** @param list<UserMessageParam> $messages */
  function send(Client $client, array $messages): Message
  {
      $response = $client->messages->create(
          model: Model::CLAUDE_OPUS_5_6,
          maxTokens: 16000,
          thinking: ['type' => 'adaptive', 'display' => 'summarized'],
          system: SYSTEM,
          tools: [GET_RECORD],
          messages: $messages,
      );
      foreach ($response->content as $block) {
          switch (true) {
              case $block instanceof \Anthropic\Messages\ThinkingBlock:
                  if ($block->thinking !== '') {
                      echo "[thinking] {$block->thinking}\n";
                  }
                  break;
              case $block instanceof \Anthropic\Messages\ToolUseBlock:
                  /** @var array{id: string} $input */
                  $input = $block->input;
                  echo "[tool_use] {$input['id']}\n";
                  break;
              case $block instanceof \Anthropic\Messages\TextBlock:
                  echo "[text] {$block->text}\n";
                  break;
          }
      }

      return $response;
  }

  /** @param list<UserMessageParam> $messages */
  function ask(Client $client, array &$messages, string $question): void
  {
      echo "> {$question}\n";
      $messages[] = UserMessageParam::with(content: $question);
      send($client, $messages);
  }

  ask(
      $client,
      $messages,
      'Will product MUG-7 sell out before a reorder lands?',
  );
  ```

  ```ruby Ruby
  require "anthropic"

  CLIENT = Anthropic::Client.new

  GET_RECORD = {
    name: "get_record",
    description: "Get a product or supplier record by ID.",
    input_schema: {
      type: "object",
      properties: {id: {type: "string"}},
      required: ["id"]
    }
  }

  SYSTEM = "After each tool result, reflect on what it shows and " \
    "plan your next step before you act."

  def send_request(messages)
    response = CLIENT.messages.create(
      model: Anthropic::Model::CLAUDE_OPUS_5_6,
      max_tokens: 16_000,
      thinking: {type: :adaptive, display: :summarized},
      system_: SYSTEM,
      tools: [GET_RECORD],
      messages: messages
    )
    response.content.each do |block|
      case block
      when Anthropic::Models::ThinkingBlock
        puts "[thinking] #{block.thinking}" unless block.thinking.empty?
      when Anthropic::Models::ToolUseBlock
        puts "[tool_use] #{block.input[:id]}"
      when Anthropic::Models::TextBlock
        puts "[text] #{block.text}"
      end
    end
    response
  end

  def ask(messages, question)
    puts "> #{question}"
    messages << {role: "user", content: question}
    send_request(messages)
  end

  messages = []
  ask(messages, "Will product MUG-7 sell out before a reorder lands?")
  ```

  ```rust Rust
  // cargo add anthropic schemars serde \
  //   --features anthropic/schemars,serde/derive
  // ...
  #[derive(Deserialize, JsonSchema)]
  struct GetRecord {
      id: String,
  }

  const SYSTEM: &str = "After each tool result, reflect on what it shows \
      and plan your next step before you act.";

  async fn send(client: &Client, params: &MessageCreateParams) -> anthropic::Result<Message> {
      let response = client.messages().create(params).await?;
      for block in &response.content {
          match block {
              ContentBlock::Thinking(block) if !block.thinking.is_empty() => {
                  println!("[thinking] {}", block.thinking)
              }
              ContentBlock::ToolUse(block) => {
                  let GetRecord { id } = block.parse_input()?;
                  println!("[tool_use] {id}")
              }
              ContentBlock::Text(block) => {
                  println!("[text] {}", block.text)
              }
              _ => {}
          }
      }
      Ok(response)
  }

  async fn ask(
      client: &Client,
      params: &mut MessageCreateParams,
      question: &str,
  ) -> anthropic::Result<()> {
      println!("> {question}");
      params.messages.push(MessageParam::user(question));
      send(client, params).await?;
      Ok(())
  }

  #[tokio::main]
  async fn main() -> anthropic::Result<()> {
      let client = Client::from_env()?;

      let tool = Tool::for_type::<GetRecord>("get_record")
          .description("Get a product or supplier record by ID.");
      let thinking = ThinkingConfigAdaptive::new().display(ThinkingDisplayMode::Summarized);

      // The params hold the messages of the conversation
      let mut params = MessageCreateParams::builder()
          .model(Model::ClaudeOpus5_6)
          .max_tokens(16_000)
          .messages([])
          .thinking(thinking)
          .system(SYSTEM)
          .add_tool(tool)
          .build();

      ask(
          &client,
          &mut params,
          "Will product MUG-7 sell out before a reorder lands?",
      )
      .await?;
      Ok(())
  }
  ```
</CodeGroup>

```text Output wrap
> Will product MUG-7 sell out before a reorder lands?
[thinking] I need the stock and sales for MUG-7 first.
[text] I'll start with the product record.
[tool_use] MUG-7
```

The response ends with a tool call, so it has no answer yet. When there’s a thinking block, it comes first, but Claude can skip thinking when the next step is obvious. A note before the call prints as text, or as thinking when it’s a [progress update](https://platform.claude.com/docs/en/build-with-claude/thinking/progress-updates).
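
Because the thinking block and the note are both optional, a block’s position doesn’t tell you what it is. This minimal offline sketch builds three plausible response shapes by hand and finds the call by its `type`. The blocks, the `call-1` ID, the `signature` value, and the `requested_ids` helper are hypothetical.

```python
# Hypothetical blocks written by hand, with a placeholder ID and signature.
THINKING = {
    "type": "thinking",
    "thinking": "I need the stock and sales for MUG-7 first.",
    "signature": "sig-a",
}
NOTE = {"type": "text", "text": "I'll start with the product record."}
CALL = {
    "type": "tool_use",
    "id": "call-1",
    "name": "get_record",
    "input": {"id": "MUG-7"},
}

# Assumption: three shapes a response that ends with a call could take.
shapes = {
    "thinking, note, call": [THINKING, NOTE, CALL],
    "note, call": [NOTE, CALL],
    "call only": [CALL],
}


def requested_ids(content: list) -> list:
    """Hypothetical helper: collect the record ID from each tool call."""
    return [
        block["input"]["id"]
        for block in content
        if block["type"] == "tool_use"
    ]


for name, content in shapes.items():
    print(f"{name}: first={content[0]['type']}, calls={requested_ids(content)}")
# thinking, note, call: first=thinking, calls=['MUG-7']
# note, call: first=text, calls=['MUG-7']
# call only: first=tool_use, calls=['MUG-7']
```

The first block differs in each shape, while filtering by `type` finds the same call every time.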

## Return tool results with the thinking

So far, the program stops at the first tool call. Add a loop that runs each call and returns its result to Claude until a response no longer stops for a tool call. Before you add the results, append the whole response to `messages` so that its thinking blocks go back unchanged.
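
To see the history this loop builds without calling the API, here is a minimal sketch that replays a fixed list of responses in place of the model. The `SCRIPT` list, its IDs and signatures, and the `thought` and `call` helpers are hypothetical, and Claude may order its calls differently.

```python
RECORDS = {
    "MUG-7": "stock: 140, weekly sales: 45, supplier: SUP-2",
    "SUP-2": "lead time: 4 weeks, minimum order: 200 units",
}


def thought(text: str, signature: str) -> dict:
    """Hypothetical helper: build a thinking block."""
    return {"type": "thinking", "thinking": text, "signature": signature}


def call(call_id: str, record_id: str) -> dict:
    """Hypothetical helper: build a get_record tool call."""
    return {
        "type": "tool_use",
        "id": call_id,
        "name": "get_record",
        "input": {"id": record_id},
    }


# Assumption: scripted responses that stand in for the model.
SCRIPT = [
    {
        "stop_reason": "tool_use",
        "content": [thought("Get the stock.", "sig-a"), call("call-1", "MUG-7")],
    },
    {
        "stop_reason": "tool_use",
        "content": [thought("Get the lead time.", "sig-b"), call("call-2", "SUP-2")],
    },
    {
        "stop_reason": "end_turn",
        "content": [
            thought("140 / 45 is about 3.1 weeks, less than 4.", "sig-c"),
            {"type": "text", "text": "Yes, it sells out before the reorder lands."},
        ],
    },
]

messages = [
    {"role": "user", "content": "Will product MUG-7 sell out before a reorder lands?"}
]
for response in SCRIPT:
    # Append the whole response first, thinking blocks included
    messages.append({"role": "assistant", "content": response["content"]})
    if response["stop_reason"] != "tool_use":
        break
    # Answer each call, matched by its ID, in one user message
    results = [
        {
            "type": "tool_result",
            "tool_use_id": block["id"],
            "content": RECORDS.get(block["input"]["id"], "Not found"),
        }
        for block in response["content"]
        if block["type"] == "tool_use"
    ]
    messages.append({"role": "user", "content": results})

# Skip the question, whose content is a plain string
for message in messages[1:]:
    print(message["role"], [block["type"] for block in message["content"]])
# assistant ['thinking', 'tool_use']
# user ['tool_result']
# assistant ['thinking', 'tool_use']
# user ['tool_result']
# assistant ['thinking', 'text']
```

Each assistant message keeps its thinking block next to the call it led to, and each result follows the call it answers. The full program, with real API requests, follows.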

<CodeGroup exclude="shell">
  ```python Python
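  import anthropic
  from anthropic.types import (
      Message,
      MessageParam,
      ToolParam,
      ToolResultBlockParam,
  )

  client = anthropic.Anthropic()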

  RECORDS = {
      "MUG-7": "stock: 140, weekly sales: 45, supplier: SUP-2",
      "MUG-9": "stock: 300, weekly sales: 30, supplier: SUP-2",
      "SUP-2": "lead time: 4 weeks, minimum order: 200 units",
  }

  get_record: ToolParam = {
      "name": "get_record",
      "description": "Get a product or supplier record by ID.",
      "input_schema": {
          "type": "object",
          "properties": {"id": {"type": "string"}},
          "required": ["id"],
      },
  }

  SYSTEM = (
      "After each tool result, reflect on what it shows and "
      "plan your next step before you act."
  )

  messages: list[MessageParam] = []


  def send() -> Message:
      response = client.messages.create(
          model="claude-opus-5-6",
          max_tokens=16000,
          thinking={"type": "adaptive", "display": "summarized"},
          system=SYSTEM,
          tools=[get_record],
          messages=messages,
      )
      for block in response.content:
          match block.type:
              case "thinking" if block.thinking:
                  print(f"[thinking] {block.thinking}")
              case "tool_use":
                  print(f"[tool_use] {block.input['id']}")
              case "text":
                  print(f"[text] {block.text}")
      return response


  def ask(question: str) -> None:
      print(f"> {question}")
      messages.append({"role": "user", "content": question})
      while True:
          response = send()
          # Send the response back whole, thinking blocks included
          messages.append({"role": "assistant", "content": response.content})
          if response.stop_reason != "tool_use":
              break
          results: list[ToolResultBlockParam] = [
              {
                  "type": "tool_result",
                  "tool_use_id": block.id,
                  "content": RECORDS.get(str(block.input["id"]), "Not found"),
              }
              for block in response.content
              if block.type == "tool_use"
          ]
          messages.append({"role": "user", "content": results})


  ask("Will product MUG-7 sell out before a reorder lands?")
  ```

  ```typescript TypeScript
  import Anthropic from "@anthropic-ai/sdk";

  const client = new Anthropic();

  const records: Record<string, string> = {
    "MUG-7": "stock: 140, weekly sales: 45, supplier: SUP-2",
    "MUG-9": "stock: 300, weekly sales: 30, supplier: SUP-2",
    "SUP-2": "lead time: 4 weeks, minimum order: 200 units"
  };

  const getRecord: Anthropic.Tool = {
    name: "get_record",
    description: "Get a product or supplier record by ID.",
    input_schema: {
      type: "object",
      properties: { id: { type: "string" } },
      required: ["id"]
    }
  };

  const system =
    "After each tool result, reflect on what it shows and " +
    "plan your next step before you act.";

  const messages: Anthropic.MessageParam[] = [];

  async function send(): Promise<Anthropic.Message> {
    const response = await client.messages.create({
      model: "claude-opus-5-6",
      max_tokens: 16000,
      thinking: { type: "adaptive", display: "summarized" },
      system,
      tools: [getRecord],
      messages
    });
    for (const block of response.content) {
      switch (block.type) {
        case "thinking":
          if (block.thinking) {
            console.log(`[thinking] ${block.thinking}`);
          }
          break;
        case "tool_use":
          console.log(`[tool_use] ${(block.input as { id: string }).id}`);
          break;
        case "text":
          console.log(`[text] ${block.text}`);
          break;
      }
    }
    return response;
  }

  async function ask(question: string): Promise<void> {
    console.log(`> ${question}`);
    messages.push({ role: "user", content: question });
    while (true) {
      const response = await send();
      // Send the response back whole, thinking blocks included
      messages.push({ role: "assistant", content: response.content });
      if (response.stop_reason !== "tool_use") {
        break;
      }
      const results: Anthropic.ToolResultBlockParam[] = [];
      for (const block of response.content) {
        if (block.type !== "tool_use") {
          continue;
        }
        const { id } = block.input as { id: string };
        results.push({
          type: "tool_result",
          tool_use_id: block.id,
          content: records[id] ?? "Not found"
        });
      }
      messages.push({ role: "user", content: results });
    }
  }

  await ask("Will product MUG-7 sell out before a reorder lands?");
  ```

  ```csharp C#
  using System.Text.Json;
  using Anthropic;
  using Anthropic.Models.Messages;

  AnthropicClient client = new();

  var records = new Dictionary<string, string>
  {
      ["MUG-7"] = "stock: 140, weekly sales: 45, supplier: SUP-2",
      ["MUG-9"] = "stock: 300, weekly sales: 30, supplier: SUP-2",
      ["SUP-2"] = "lead time: 4 weeks, minimum order: 200 units",
  };

  var getRecord = new Tool
  {
      Name = "get_record",
      Description = "Get a product or supplier record by ID.",
      InputSchema = new InputSchema
      {
          Properties = new Dictionary<string, JsonElement>
          {
              ["id"] = JsonSerializer.SerializeToElement(
                  new { type = "string" }),
          },
          Required = ["id"],
      },
  };

  const string SystemPrompt =
      "After each tool result, reflect on what it shows and "
      + "plan your next step before you act.";

  List<MessageParam> messages = [];

  async Task<Message> Send()
  {
      var response = await client.Messages.Create(new MessageCreateParams
      {
          Model = Model.ClaudeOpus5_6,
          MaxTokens = 16000,
          Thinking = new ThinkingConfigAdaptive
          {
              Display = Display.Summarized,
          },
          System = SystemPrompt,
          Tools = [getRecord],
          Messages = messages,
      });
      foreach (var block in response.Content)
      {
          if (block.TryPickThinking(out var thinking)
              && thinking.Thinking != "")
              Console.WriteLine($"[thinking] {thinking.Thinking}");
          else if (block.TryPickToolUse(out var toolUse))
              Console.WriteLine($"[tool_use] {toolUse.Input["id"]}");
          else if (block.TryPickText(out var text))
              Console.WriteLine($"[text] {text.Text}");
      }
      return response;
  }

  async Task Ask(string question)
  {
      Console.WriteLine($"> {question}");
      messages.Add(new UserMessageParam { Content = question });
      while (true)
      {
          var response = await Send();
          // Send the response back whole, thinking blocks included
          messages.Add(new AssistantMessageParam
          {
              Content = response.Content
                  .Select(block => new ContentBlockParam(block.Json))
                  .ToList(),
          });
          if (response.StopReason != StopReason.ToolUse) break;
          List<ContentBlockParam> results = [];
          foreach (var block in response.Content)
          {
              if (!block.TryPickToolUse(out var toolUse)) continue;
              var id = toolUse.Input["id"].ToString();
              results.Add(new ToolResultBlockParam(toolUse.ID)
              {
                  Content = records.GetValueOrDefault(id, "Not found"),
              });
          }
          messages.Add(new UserMessageParam { Content = results });
      }
  }

  await Ask("Will product MUG-7 sell out before a reorder lands?");
  ```

  ```go Go
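  package main

  import (
  	"context"
  	"encoding/json"
  	"fmt"
  	"log"

  	"github.com/anthropics/anthropic-sdk-go/v2"
  )

  var client = anthropic.NewClient()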

  var records = map[string]string{
  	"MUG-7": "stock: 140, weekly sales: 45, supplier: SUP-2",
  	"MUG-9": "stock: 300, weekly sales: 30, supplier: SUP-2",
  	"SUP-2": "lead time: 4 weeks, minimum order: 200 units",
  }

  var getRecord = anthropic.ToolParam{
  	Name: "get_record",
  	Description: anthropic.String(
  		"Get a product or supplier record by ID.",
  	),
  	InputSchema: anthropic.ToolInputSchemaParam{
  		Properties: map[string]any{
  			"id": map[string]any{"type": "string"},
  		},
  		Required: []string{"id"},
  	},
  }

  const systemPrompt = "After each tool result, reflect on what it shows " +
  	"and plan your next step before you act."

  var messages []anthropic.MessageParam

  func recordID(toolUse anthropic.ToolUseBlock) string {
  	var input struct {
  		ID string `json:"id"`
  	}
  	if err := json.Unmarshal(toolUse.Input, &input); err != nil {
  		log.Fatal(err)
  	}
  	return input.ID
  }

  func send() *anthropic.Message {
  	ctx := context.Background()
  	adaptive := &anthropic.ThinkingConfigAdaptiveParam{
  		Display: anthropic.ThinkingConfigAdaptiveDisplaySummarized,
  	}
  	response, err := client.Messages.New(ctx, anthropic.MessageNewParams{
  		Model:     anthropic.ModelClaudeOpus5_6,
  		MaxTokens: 16000,
  		Thinking: anthropic.ThinkingConfigParamUnion{
  			OfAdaptive: adaptive,
  		},
  		System:   []anthropic.TextBlockParam{{Text: systemPrompt}},
  		Tools:    []anthropic.ToolUnionParam{{OfTool: &getRecord}},
  		Messages: messages,
  	})
  	if err != nil {
  		log.Fatal(err)
  	}
  	for _, block := range response.Content {
  		switch block := block.AsAny().(type) {
  		case anthropic.ThinkingBlock:
  			if block.Thinking != "" {
  				fmt.Println("[thinking]", block.Thinking)
  			}
  		case anthropic.ToolUseBlock:
  			fmt.Println("[tool_use]", recordID(block))
  		case anthropic.TextBlock:
  			fmt.Println("[text]", block.Text)
  		}
  	}
  	return response
  }

  func ask(question string) {
  	fmt.Println(">", question)
  	messages = append(
  		messages,
  		anthropic.NewUserMessage(anthropic.NewTextBlock(question)),
  	)
  	for {
  		response := send()
  		// Send the response back whole, thinking blocks included
  		messages = append(messages, response.ToParam())
  		if response.StopReason != anthropic.StopReasonToolUse {
  			break
  		}
  		var results []anthropic.ContentBlockParamUnion
  		for _, block := range response.Content {
  			if toolUse, ok := block.AsAny().(anthropic.ToolUseBlock); ok {
  				record, found := records[recordID(toolUse)]
  				if !found {
  					record = "Not found"
  				}
  				results = append(results, anthropic.NewToolResultBlock(
  					toolUse.ID, record, false,
  				))
  			}
  		}
  		messages = append(messages, anthropic.NewUserMessage(results...))
  	}
  }

  func main() {
  	ask("Will product MUG-7 sell out before a reorder lands?")
  }
  ```

  ```java Java
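  // A compact source file: IO.println and void main() need Java 25 or later
  import com.anthropic.client.AnthropicClient;
  import com.anthropic.client.okhttp.AnthropicOkHttpClient;
  import com.anthropic.core.JsonValue;
  import com.anthropic.models.messages.ContentBlockParam;
  import com.anthropic.models.messages.Message;
  import com.anthropic.models.messages.MessageCreateParams;
  import com.anthropic.models.messages.Model;
  import com.anthropic.models.messages.StopReason;
  import com.anthropic.models.messages.ThinkingConfigAdaptive;
  import com.anthropic.models.messages.Tool;
  import com.anthropic.models.messages.ToolResultBlockParam;
  import com.anthropic.models.messages.ToolUseBlock;
  import java.util.ArrayList;
  import java.util.List;
  import java.util.Map;

  final AnthropicClient client = AnthropicOkHttpClient.fromEnv();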

  final Map<String, String> records = Map.of(
      "MUG-7", "stock: 140, weekly sales: 45, supplier: SUP-2",
      "MUG-9", "stock: 300, weekly sales: 30, supplier: SUP-2",
      "SUP-2", "lead time: 4 weeks, minimum order: 200 units");

  final Tool getRecord = Tool.builder()
      .name("get_record")
      .description("Get a product or supplier record by ID.")
      .inputSchema(Tool.InputSchema.builder()
          .properties(
              JsonValue.from(Map.of("id", Map.of("type", "string"))))
          .required(List.of("id"))
          .build())
      .build();

  // The builder holds the messages of the conversation
  final MessageCreateParams.Builder params = MessageCreateParams.builder()
      .model(Model.CLAUDE_OPUS_5_6)
      .maxTokens(16000L)
      .thinking(ThinkingConfigAdaptive.builder()
          .display(ThinkingConfigAdaptive.Display.SUMMARIZED)
          .build())
      .system("After each tool result, reflect on what it shows and "
          + "plan your next step before you act.")
      .addTool(getRecord);

  String recordId(ToolUseBlock toolUse) {
      return String.valueOf(toolUse._input().convert(Map.class).get("id"));
  }

  Message send() {
      Message response = client.messages().create(params.build());
      for (var block : response.content()) {
          block.thinking()
              .filter(thinking -> !thinking.thinking().isEmpty())
              .ifPresent(thinking ->
                  IO.println("[thinking] " + thinking.thinking()));
          block.toolUse()
              .ifPresent(call -> IO.println("[tool_use] " + recordId(call)));
          block.text()
              .ifPresent(text -> IO.println("[text] " + text.text()));
      }
      return response;
  }

  void ask(String question) {
      IO.println("> " + question);
      params.addUserMessage(question);
      while (true) {
          Message response = send();
          // Send the response back whole, thinking blocks included
          params.addMessage(response);
          if (!StopReason.TOOL_USE.equals(
                  response.stopReason().orElse(null))) {
              break;
          }
          List<ContentBlockParam> results = new ArrayList<>();
          for (var block : response.content()) {
              block.toolUse().ifPresent(toolUse -> results.add(
                  ContentBlockParam.ofToolResult(
                      ToolResultBlockParam.builder()
                          .toolUseId(toolUse.id())
                          .content(records.getOrDefault(
                              recordId(toolUse), "Not found"))
                          .build())));
          }
          params.addUserMessageOfContentBlockParams(results);
      }
  }

  void main() {
      ask("Will product MUG-7 sell out before a reorder lands?");
  }
  ```

  ```php PHP
  $client = new Client();

  const RECORDS = [
      'MUG-7' => 'stock: 140, weekly sales: 45, supplier: SUP-2',
      'MUG-9' => 'stock: 300, weekly sales: 30, supplier: SUP-2',
      'SUP-2' => 'lead time: 4 weeks, minimum order: 200 units',
  ];

  const GET_RECORD = [
      'name' => 'get_record',
      'description' => 'Get a product or supplier record by ID.',
      'inputSchema' => [
          'type' => 'object',
          'properties' => ['id' => ['type' => 'string']],
          'required' => ['id'],
      ],
  ];

  const SYSTEM = 'After each tool result, reflect on what it shows and '
      . 'plan your next step before you act.';

  $messages = [];

  /** @param list<UserMessageParam|AssistantMessageParam> $messages */
  function send(Client $client, array $messages): Message
  {
      $response = $client->messages->create(
          model: Model::CLAUDE_OPUS_5_6,
          maxTokens: 16000,
          thinking: ['type' => 'adaptive', 'display' => 'summarized'],
          system: SYSTEM,
          tools: [GET_RECORD],
          messages: $messages,
      );
      foreach ($response->content as $block) {
          switch (true) {
              case $block instanceof \Anthropic\Messages\ThinkingBlock:
                  if ($block->thinking !== '') {
                      echo "[thinking] {$block->thinking}\n";
                  }
                  break;
              case $block instanceof \Anthropic\Messages\ToolUseBlock:
                  /** @var array{id: string} $input */
                  $input = $block->input;
                  echo "[tool_use] {$input['id']}\n";
                  break;
              case $block instanceof \Anthropic\Messages\TextBlock:
                  echo "[text] {$block->text}\n";
                  break;
          }
      }

      return $response;
  }

  /** @param list<UserMessageParam|AssistantMessageParam> $messages */
  function ask(Client $client, array &$messages, string $question): void
  {
      echo "> {$question}\n";
      $messages[] = UserMessageParam::with(content: $question);
      while (true) {
          $response = send($client, $messages);
          // Send the response back whole, thinking blocks included
          $messages[] = AssistantMessageParam::fromArray([
              'content' => $response->content,
          ]);
          if ($response->stopReason !== 'tool_use') {
              break;
          }
          $results = [];
          foreach ($response->content as $block) {
              if ($block instanceof \Anthropic\Messages\ToolUseBlock) {
                  /** @var array{id: string} $input */
                  $input = $block->input;
                  $results[] = ToolResultBlockParam::with(
                      toolUseID: $block->id,
                      content: RECORDS[$input['id']] ?? 'Not found',
                  );
              }
          }
          $messages[] = UserMessageParam::with(content: $results);
      }
  }

  ask(
      $client,
      $messages,
      'Will product MUG-7 sell out before a reorder lands?',
  );
  ```

  ```ruby Ruby
  require "anthropic"

  CLIENT = Anthropic::Client.new

  RECORDS = {
    "MUG-7" => "stock: 140, weekly sales: 45, supplier: SUP-2",
    "MUG-9" => "stock: 300, weekly sales: 30, supplier: SUP-2",
    "SUP-2" => "lead time: 4 weeks, minimum order: 200 units"
  }

  GET_RECORD = {
    name: "get_record",
    description: "Get a product or supplier record by ID.",
    input_schema: {
      type: "object",
      properties: {id: {type: "string"}},
      required: ["id"]
    }
  }

  SYSTEM = "After each tool result, reflect on what it shows and " \
    "plan your next step before you act."

  def send_request(messages)
    response = CLIENT.messages.create(
      model: Anthropic::Model::CLAUDE_OPUS_5_6,
      max_tokens: 16_000,
      thinking: {type: :adaptive, display: :summarized},
      system_: SYSTEM,
      tools: [GET_RECORD],
      messages: messages
    )
    response.content.each do |block|
      case block
      when Anthropic::Models::ThinkingBlock
        puts "[thinking] #{block.thinking}" unless block.thinking.empty?
      when Anthropic::Models::ToolUseBlock
        puts "[tool_use] #{block.input[:id]}"
      when Anthropic::Models::TextBlock
        puts "[text] #{block.text}"
      end
    end
    response
  end

  def ask(messages, question)
    puts "> #{question}"
    messages << {role: "user", content: question}
    loop do
      response = send_request(messages)
      # Send the response back whole, thinking blocks included
      messages << {role: "assistant", content: response.content}
      break unless response.stop_reason == :tool_use

      calls = response.content.grep(Anthropic::Models::ToolUseBlock)
      results = calls.map do |block|
        {
          type: "tool_result",
          tool_use_id: block.id,
          content: RECORDS.fetch(block.input[:id], "Not found")
        }
      end
      messages << {role: "user", content: results}
    end
  end

  messages = []
  ask(messages, "Will product MUG-7 sell out before a reorder lands?")
  ```

  ```rust Rust
  // cargo add anthropic schemars serde \
  //   --features anthropic/schemars,serde/derive
  // ...
  #[derive(Deserialize, JsonSchema)]
  struct GetRecord {
      id: String,
  }

  const SYSTEM: &str = "After each tool result, reflect on what it shows \
      and plan your next step before you act.";

  fn get_record(id: &str) -> &'static str {
      match id {
          "MUG-7" => "stock: 140, weekly sales: 45, supplier: SUP-2",
          "MUG-9" => "stock: 300, weekly sales: 30, supplier: SUP-2",
          "SUP-2" => "lead time: 4 weeks, minimum order: 200 units",
          _ => "Not found",
      }
  }

  async fn send(client: &Client, params: &MessageCreateParams) -> anthropic::Result<Message> {
      let response = client.messages().create(params).await?;
      for block in &response.content {
          match block {
              ContentBlock::Thinking(block) if !block.thinking.is_empty() => {
                  println!("[thinking] {}", block.thinking)
              }
              ContentBlock::ToolUse(block) => {
                  let GetRecord { id } = block.parse_input()?;
                  println!("[tool_use] {id}")
              }
              ContentBlock::Text(block) => {
                  println!("[text] {}", block.text)
              }
              _ => {}
          }
      }
      Ok(response)
  }

  async fn ask(
      client: &Client,
      params: &mut MessageCreateParams,
      question: &str,
  ) -> anthropic::Result<()> {
      println!("> {question}");
      params.messages.push(MessageParam::user(question));
      loop {
          let response = send(client, params).await?;
          // Send the response back whole, thinking blocks included
          params.messages.push(response.clone().into());
          if response.stop_reason != Some(StopReason::ToolUse) {
              break;
          }
          let tool_results: Vec<_> = response
              .tool_uses()
              .map(|call| match call.parse_input::<GetRecord>() {
                  Ok(input) => call.result(get_record(&input.id)),
                  Err(error) => call.error_result(error.to_string()),
              })
              .collect();
          params.messages.push(MessageParam::user(tool_results));
      }
      Ok(())
  }

  #[tokio::main]
  async fn main() -> anthropic::Result<()> {
      let client = Client::from_env()?;

      let tool = Tool::for_type::<GetRecord>("get_record")
          .description("Get a product or supplier record by ID.");
      let thinking = ThinkingConfigAdaptive::new().display(ThinkingDisplayMode::Summarized);

      // The params hold the messages of the conversation
      let mut params = MessageCreateParams::builder()
          .model(Model::ClaudeOpus5_6)
          .max_tokens(16_000)
          .messages([])
          .thinking(thinking)
          .system(SYSTEM)
          .add_tool(tool)
          .build();

      ask(
          &client,
          &mut params,
          "Will product MUG-7 sell out before a reorder lands?",
      )
      .await?;
      Ok(())
  }
  ```
</CodeGroup>

```text Output wrap
> Will product MUG-7 sell out before a reorder lands?
[thinking] I need the stock and sales for MUG-7 first.
[text] I'll start with the product record.
[tool_use] MUG-7
[thinking] 140 units at 45 a week is about 3 weeks. I need the lead time for SUP-2.
[text] Stock covers about 3 weeks. Next, I'll check the supplier.
[tool_use] SUP-2
[thinking] The lead time is 4 weeks, so there's a gap of about 1 week.
[text] Yes. MUG-7 sells out in about 3 weeks, and a reorder takes 4.
```
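
You can check the numbers in this output by hand. This minimal sketch redoes the arithmetic from the MUG-7 and SUP-2 records, assuming sales stay steady and the reorder is placed today. The `stockout_gap` function is a hypothetical helper, not part of the agent.

```python
def stockout_gap(stock: int, weekly_sales: int, lead_time_weeks: int) -> float:
    """Hypothetical helper: weeks with no stock before a reorder arrives."""
    # Assumption: sales stay steady and the order is placed today
    weeks_of_stock = stock / weekly_sales
    # No gap if the stock outlasts the lead time
    return max(0.0, lead_time_weeks - weeks_of_stock)


# MUG-7: 140 units at 45 a week. SUP-2: 4-week lead time.
gap = stockout_gap(stock=140, weekly_sales=45, lead_time_weeks=4)
print(f"{gap:.1f} weeks without stock")  # 0.9 weeks without stock
```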

The three requests behind the output make up one assistant turn. Claude thinks again after each tool result, which is called [interleaved thinking](https://platform.claude.com/docs/en/build-with-claude/thinking/interleaved). If the loop edited or rebuilt the thinking blocks before sending them back, the API would return a 400 error. [Thinking with tool use](https://platform.claude.com/docs/en/build-with-claude/thinking/reference/tool-use) has the rules.
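
To see what counts as rebuilding, this minimal sketch compares the thinking blocks you received with the ones you're about to send. It uses plain dictionaries in place of SDK objects. The `signature` and tool `id` values are placeholders, and both functions are hypothetical helpers, not the check the API runs.

```python
# The first response of the turn, with placeholder signature and id values
received = [
    {
        "type": "thinking",
        "thinking": "I need the stock and sales for MUG-7 first.",
        "signature": "placeholder-signature",
    },
    {"type": "text", "text": "I'll start with the product record."},
    {
        "type": "tool_use",
        "id": "placeholder-id",
        "name": "get_record",
        "input": {"id": "MUG-7"},
    },
]


def thinking_blocks(content: list[dict]) -> list[dict]:
    """Hypothetical helper: keep only the thinking blocks, in order."""
    kinds = ("thinking", "redacted_thinking")
    return [block for block in content if block["type"] in kinds]


def thinking_unchanged(original: list[dict], outgoing: list[dict]) -> bool:
    """Hypothetical helper: True if the thinking blocks match exactly."""
    return thinking_blocks(original) == thinking_blocks(outgoing)


# Whole: the same blocks go back, as in the loop
whole = list(received)

# Rebuilt: each block is copied field by field and loses its signature
rebuilt = [
    {key: value for key, value in block.items() if key != "signature"}
    for block in received
]

print(thinking_unchanged(received, whole))  # True
print(thinking_unchanged(received, rebuilt))  # False
```

Appending the response content as is avoids this mistake, because no code has to list the fields of a block.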

## Ask a follow-up question

So far, the agent answers one question. To ask a second one, call `ask` again with the same `messages`. The history already holds the earlier thinking, so nothing else in the code changes.

<CodeGroup exclude="shell">
  ```python Python
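  import anthropic
  from anthropic.types import (
      Message,
      MessageParam,
      ToolParam,
      ToolResultBlockParam,
  )

  client = anthropic.Anthropic()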

  RECORDS = {
      "MUG-7": "stock: 140, weekly sales: 45, supplier: SUP-2",
      "MUG-9": "stock: 300, weekly sales: 30, supplier: SUP-2",
      "SUP-2": "lead time: 4 weeks, minimum order: 200 units",
  }

  get_record: ToolParam = {
      "name": "get_record",
      "description": "Get a product or supplier record by ID.",
      "input_schema": {
          "type": "object",
          "properties": {"id": {"type": "string"}},
          "required": ["id"],
      },
  }

  SYSTEM = (
      "After each tool result, reflect on what it shows and "
      "plan your next step before you act."
  )

  messages: list[MessageParam] = []


  def send() -> Message:
      response = client.messages.create(
          model="claude-opus-5-6",
          max_tokens=16000,
          thinking={"type": "adaptive", "display": "summarized"},
          system=SYSTEM,
          tools=[get_record],
          messages=messages,
      )
      for block in response.content:
          match block.type:
              case "thinking" if block.thinking:
                  print(f"[thinking] {block.thinking}")
              case "tool_use":
                  print(f"[tool_use] {block.input['id']}")
              case "text":
                  print(f"[text] {block.text}")
      return response


  def ask(question: str) -> None:
      print(f"> {question}")
      messages.append({"role": "user", "content": question})
      while True:
          response = send()
          # Send the response back whole, thinking blocks included
          messages.append({"role": "assistant", "content": response.content})
          if response.stop_reason != "tool_use":
              break
          results: list[ToolResultBlockParam] = [
              {
                  "type": "tool_result",
                  "tool_use_id": block.id,
                  "content": RECORDS.get(str(block.input["id"]), "Not found"),
              }
              for block in response.content
              if block.type == "tool_use"
          ]
          messages.append({"role": "user", "content": results})


  ask("Will product MUG-7 sell out before a reorder lands?")
  ask("How about MUG-9? Can both share one order?")
  ```

  ```typescript TypeScript
  import Anthropic from "@anthropic-ai/sdk";

  const client = new Anthropic();

  const records: Record<string, string> = {
    "MUG-7": "stock: 140, weekly sales: 45, supplier: SUP-2",
    "MUG-9": "stock: 300, weekly sales: 30, supplier: SUP-2",
    "SUP-2": "lead time: 4 weeks, minimum order: 200 units"
  };

  const getRecord: Anthropic.Tool = {
    name: "get_record",
    description: "Get a product or supplier record by ID.",
    input_schema: {
      type: "object",
      properties: { id: { type: "string" } },
      required: ["id"]
    }
  };

  const system =
    "After each tool result, reflect on what it shows and " +
    "plan your next step before you act.";

  const messages: Anthropic.MessageParam[] = [];

  async function send(): Promise<Anthropic.Message> {
    const response = await client.messages.create({
      model: "claude-opus-5-6",
      max_tokens: 16000,
      thinking: { type: "adaptive", display: "summarized" },
      system,
      tools: [getRecord],
      messages
    });
    for (const block of response.content) {
      switch (block.type) {
        case "thinking":
          if (block.thinking) {
            console.log(`[thinking] ${block.thinking}`);
          }
          break;
        case "tool_use":
          console.log(`[tool_use] ${(block.input as { id: string }).id}`);
          break;
        case "text":
          console.log(`[text] ${block.text}`);
          break;
      }
    }
    return response;
  }

  async function ask(question: string): Promise<void> {
    console.log(`> ${question}`);
    messages.push({ role: "user", content: question });
    while (true) {
      const response = await send();
      // Send the response back whole, thinking blocks included
      messages.push({ role: "assistant", content: response.content });
      if (response.stop_reason !== "tool_use") {
        break;
      }
      const results: Anthropic.ToolResultBlockParam[] = [];
      for (const block of response.content) {
        if (block.type !== "tool_use") {
          continue;
        }
        const { id } = block.input as { id: string };
        results.push({
          type: "tool_result",
          tool_use_id: block.id,
          content: records[id] ?? "Not found"
        });
      }
      messages.push({ role: "user", content: results });
    }
  }

  await ask("Will product MUG-7 sell out before a reorder lands?");
  await ask("How about MUG-9? Can both share one order?");
  ```

  ```csharp C#
  using System.Text.Json;
  using Anthropic;
  using Anthropic.Models.Messages;

  AnthropicClient client = new();

  var records = new Dictionary<string, string>
  {
      ["MUG-7"] = "stock: 140, weekly sales: 45, supplier: SUP-2",
      ["MUG-9"] = "stock: 300, weekly sales: 30, supplier: SUP-2",
      ["SUP-2"] = "lead time: 4 weeks, minimum order: 200 units",
  };

  var getRecord = new Tool
  {
      Name = "get_record",
      Description = "Get a product or supplier record by ID.",
      InputSchema = new InputSchema
      {
          Properties = new Dictionary<string, JsonElement>
          {
              ["id"] = JsonSerializer.SerializeToElement(
                  new { type = "string" }),
          },
          Required = ["id"],
      },
  };

  const string SystemPrompt =
      "After each tool result, reflect on what it shows and "
      + "plan your next step before you act.";

  List<MessageParam> messages = [];

  async Task<Message> Send()
  {
      var response = await client.Messages.Create(new MessageCreateParams
      {
          Model = Model.ClaudeOpus5_6,
          MaxTokens = 16000,
          Thinking = new ThinkingConfigAdaptive
          {
              Display = Display.Summarized,
          },
          System = SystemPrompt,
          Tools = [getRecord],
          Messages = messages,
      });
      foreach (var block in response.Content)
      {
          if (block.TryPickThinking(out var thinking)
              && thinking.Thinking != "")
              Console.WriteLine($"[thinking] {thinking.Thinking}");
          else if (block.TryPickToolUse(out var toolUse))
              Console.WriteLine($"[tool_use] {toolUse.Input["id"]}");
          else if (block.TryPickText(out var text))
              Console.WriteLine($"[text] {text.Text}");
      }
      return response;
  }

  async Task Ask(string question)
  {
      Console.WriteLine($"> {question}");
      messages.Add(new UserMessageParam { Content = question });
      while (true)
      {
          var response = await Send();
          // Send the response back whole, thinking blocks included
          messages.Add(new AssistantMessageParam
          {
              Content = response.Content
                  .Select(block => new ContentBlockParam(block.Json))
                  .ToList(),
          });
          if (response.StopReason != StopReason.ToolUse) break;
          List<ContentBlockParam> results = [];
          foreach (var block in response.Content)
          {
              if (!block.TryPickToolUse(out var toolUse)) continue;
              var id = toolUse.Input["id"].ToString();
              results.Add(new ToolResultBlockParam(toolUse.ID)
              {
                  Content = records.GetValueOrDefault(id, "Not found"),
              });
          }
          messages.Add(new UserMessageParam { Content = results });
      }
  }

  await Ask("Will product MUG-7 sell out before a reorder lands?");
  await Ask("How about MUG-9? Can both share one order?");
  ```

  ```go Go
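  package main

  import (
  	"context"
  	"encoding/json"
  	"fmt"
  	"log"

  	"github.com/anthropics/anthropic-sdk-go/v2"
  )

  var client = anthropic.NewClient()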

  var records = map[string]string{
  	"MUG-7": "stock: 140, weekly sales: 45, supplier: SUP-2",
  	"MUG-9": "stock: 300, weekly sales: 30, supplier: SUP-2",
  	"SUP-2": "lead time: 4 weeks, minimum order: 200 units",
  }

  var getRecord = anthropic.ToolParam{
  	Name: "get_record",
  	Description: anthropic.String(
  		"Get a product or supplier record by ID.",
  	),
  	InputSchema: anthropic.ToolInputSchemaParam{
  		Properties: map[string]any{
  			"id": map[string]any{"type": "string"},
  		},
  		Required: []string{"id"},
  	},
  }

  const systemPrompt = "After each tool result, reflect on what it shows " +
  	"and plan your next step before you act."

  var messages []anthropic.MessageParam

  func recordID(toolUse anthropic.ToolUseBlock) string {
  	var input struct {
  		ID string `json:"id"`
  	}
  	if err := json.Unmarshal(toolUse.Input, &input); err != nil {
  		log.Fatal(err)
  	}
  	return input.ID
  }

  func send() *anthropic.Message {
  	ctx := context.Background()
  	adaptive := &anthropic.ThinkingConfigAdaptiveParam{
  		Display: anthropic.ThinkingConfigAdaptiveDisplaySummarized,
  	}
  	response, err := client.Messages.New(ctx, anthropic.MessageNewParams{
  		Model:     anthropic.ModelClaudeOpus5_6,
  		MaxTokens: 16000,
  		Thinking: anthropic.ThinkingConfigParamUnion{
  			OfAdaptive: adaptive,
  		},
  		System:   []anthropic.TextBlockParam{{Text: systemPrompt}},
  		Tools:    []anthropic.ToolUnionParam{{OfTool: &getRecord}},
  		Messages: messages,
  	})
  	if err != nil {
  		log.Fatal(err)
  	}
  	for _, block := range response.Content {
  		switch block := block.AsAny().(type) {
  		case anthropic.ThinkingBlock:
  			if block.Thinking != "" {
  				fmt.Println("[thinking]", block.Thinking)
  			}
  		case anthropic.ToolUseBlock:
  			fmt.Println("[tool_use]", recordID(block))
  		case anthropic.TextBlock:
  			fmt.Println("[text]", block.Text)
  		}
  	}
  	return response
  }

  func ask(question string) {
  	fmt.Println(">", question)
  	messages = append(
  		messages,
  		anthropic.NewUserMessage(anthropic.NewTextBlock(question)),
  	)
  	for {
  		response := send()
  		// Send the response back whole, thinking blocks included
  		messages = append(messages, response.ToParam())
  		if response.StopReason != anthropic.StopReasonToolUse {
  			break
  		}
  		var results []anthropic.ContentBlockParamUnion
  		for _, block := range response.Content {
  			if toolUse, ok := block.AsAny().(anthropic.ToolUseBlock); ok {
  				record, found := records[recordID(toolUse)]
  				if !found {
  					record = "Not found"
  				}
  				results = append(results, anthropic.NewToolResultBlock(
  					toolUse.ID, record, false,
  				))
  			}
  		}
  		messages = append(messages, anthropic.NewUserMessage(results...))
  	}
  }

  func main() {
  	ask("Will product MUG-7 sell out before a reorder lands?")
  	ask("How about MUG-9? Can both share one order?")
  }
  ```

  ```java Java
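  import com.anthropic.client.AnthropicClient;
  import com.anthropic.client.okhttp.AnthropicOkHttpClient;
  import com.anthropic.core.JsonValue;
  import com.anthropic.models.messages.*;

  final AnthropicClient client = AnthropicOkHttpClient.fromEnv();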

  final Map<String, String> records = Map.of(
      "MUG-7", "stock: 140, weekly sales: 45, supplier: SUP-2",
      "MUG-9", "stock: 300, weekly sales: 30, supplier: SUP-2",
      "SUP-2", "lead time: 4 weeks, minimum order: 200 units");

  final Tool getRecord = Tool.builder()
      .name("get_record")
      .description("Get a product or supplier record by ID.")
      .inputSchema(Tool.InputSchema.builder()
          .properties(
              JsonValue.from(Map.of("id", Map.of("type", "string"))))
          .required(List.of("id"))
          .build())
      .build();

  // The builder holds the messages of the conversation
  final MessageCreateParams.Builder params = MessageCreateParams.builder()
      .model(Model.CLAUDE_OPUS_5_6)
      .maxTokens(16000L)
      .thinking(ThinkingConfigAdaptive.builder()
          .display(ThinkingConfigAdaptive.Display.SUMMARIZED)
          .build())
      .system("After each tool result, reflect on what it shows and "
          + "plan your next step before you act.")
      .addTool(getRecord);

  String recordId(ToolUseBlock toolUse) {
      return String.valueOf(toolUse._input().convert(Map.class).get("id"));
  }

  Message send() {
      Message response = client.messages().create(params.build());
      for (var block : response.content()) {
          block.thinking()
              .filter(thinking -> !thinking.thinking().isEmpty())
              .ifPresent(thinking ->
                  IO.println("[thinking] " + thinking.thinking()));
          block.toolUse()
              .ifPresent(call -> IO.println("[tool_use] " + recordId(call)));
          block.text()
              .ifPresent(text -> IO.println("[text] " + text.text()));
      }
      return response;
  }

  void ask(String question) {
      IO.println("> " + question);
      params.addUserMessage(question);
      while (true) {
          Message response = send();
          // Send the response back whole, thinking blocks included
          params.addMessage(response);
          if (!StopReason.TOOL_USE.equals(
                  response.stopReason().orElse(null))) {
              break;
          }
          List<ContentBlockParam> results = new ArrayList<>();
          for (var block : response.content()) {
              block.toolUse().ifPresent(toolUse -> results.add(
                  ContentBlockParam.ofToolResult(
                      ToolResultBlockParam.builder()
                          .toolUseId(toolUse.id())
                          .content(records.getOrDefault(
                              recordId(toolUse), "Not found"))
                          .build())));
          }
          params.addUserMessageOfContentBlockParams(results);
      }
  }

  void main() {
      ask("Will product MUG-7 sell out before a reorder lands?");
      ask("How about MUG-9? Can both share one order?");
  }
  ```

  ```php PHP
  $client = new Client();

  const RECORDS = [
      'MUG-7' => 'stock: 140, weekly sales: 45, supplier: SUP-2',
      'MUG-9' => 'stock: 300, weekly sales: 30, supplier: SUP-2',
      'SUP-2' => 'lead time: 4 weeks, minimum order: 200 units',
  ];

  const GET_RECORD = [
      'name' => 'get_record',
      'description' => 'Get a product or supplier record by ID.',
      'inputSchema' => [
          'type' => 'object',
          'properties' => ['id' => ['type' => 'string']],
          'required' => ['id'],
      ],
  ];

  const SYSTEM = 'After each tool result, reflect on what it shows and '
      . 'plan your next step before you act.';

  $messages = [];

  /** @param list<UserMessageParam|AssistantMessageParam> $messages */
  function send(Client $client, array $messages): Message
  {
      $response = $client->messages->create(
          model: Model::CLAUDE_OPUS_5_6,
          maxTokens: 16000,
          thinking: ['type' => 'adaptive', 'display' => 'summarized'],
          system: SYSTEM,
          tools: [GET_RECORD],
          messages: $messages,
      );
      foreach ($response->content as $block) {
          switch (true) {
              case $block instanceof \Anthropic\Messages\ThinkingBlock:
                  if ($block->thinking !== '') {
                      echo "[thinking] {$block->thinking}\n";
                  }
                  break;
              case $block instanceof \Anthropic\Messages\ToolUseBlock:
                  /** @var array{id: string} $input */
                  $input = $block->input;
                  echo "[tool_use] {$input['id']}\n";
                  break;
              case $block instanceof \Anthropic\Messages\TextBlock:
                  echo "[text] {$block->text}\n";
                  break;
          }
      }

      return $response;
  }

  /** @param list<UserMessageParam|AssistantMessageParam> $messages */
  function ask(Client $client, array &$messages, string $question): void
  {
      echo "> {$question}\n";
      $messages[] = UserMessageParam::with(content: $question);
      while (true) {
          $response = send($client, $messages);
          // Send the response back whole, thinking blocks included
          $messages[] = AssistantMessageParam::fromArray([
              'content' => $response->content,
          ]);
          if ($response->stopReason !== 'tool_use') {
              break;
          }
          $results = [];
          foreach ($response->content as $block) {
              if ($block instanceof \Anthropic\Messages\ToolUseBlock) {
                  /** @var array{id: string} $input */
                  $input = $block->input;
                  $results[] = ToolResultBlockParam::with(
                      toolUseID: $block->id,
                      content: RECORDS[$input['id']] ?? 'Not found',
                  );
              }
          }
          $messages[] = UserMessageParam::with(content: $results);
      }
  }

  ask(
      $client,
      $messages,
      'Will product MUG-7 sell out before a reorder lands?',
  );
  ask($client, $messages, 'How about MUG-9? Can both share one order?');
  ```

  ```ruby Ruby
  require "anthropic"

  CLIENT = Anthropic::Client.new

  RECORDS = {
    "MUG-7" => "stock: 140, weekly sales: 45, supplier: SUP-2",
    "MUG-9" => "stock: 300, weekly sales: 30, supplier: SUP-2",
    "SUP-2" => "lead time: 4 weeks, minimum order: 200 units"
  }

  GET_RECORD = {
    name: "get_record",
    description: "Get a product or supplier record by ID.",
    input_schema: {
      type: "object",
      properties: {id: {type: "string"}},
      required: ["id"]
    }
  }

  SYSTEM = "After each tool result, reflect on what it shows and " \
    "plan your next step before you act."

  def send_request(messages)
    response = CLIENT.messages.create(
      model: Anthropic::Model::CLAUDE_OPUS_5_6,
      max_tokens: 16_000,
      thinking: {type: :adaptive, display: :summarized},
      system_: SYSTEM,
      tools: [GET_RECORD],
      messages: messages
    )
    response.content.each do |block|
      case block
      when Anthropic::Models::ThinkingBlock
        puts "[thinking] #{block.thinking}" unless block.thinking.empty?
      when Anthropic::Models::ToolUseBlock
        puts "[tool_use] #{block.input[:id]}"
      when Anthropic::Models::TextBlock
        puts "[text] #{block.text}"
      end
    end
    response
  end

  def ask(messages, question)
    puts "> #{question}"
    messages << {role: "user", content: question}
    loop do
      response = send_request(messages)
      # Send the response back whole, thinking blocks included
      messages << {role: "assistant", content: response.content}
      break unless response.stop_reason == :tool_use

      calls = response.content.grep(Anthropic::Models::ToolUseBlock)
      results = calls.map do |block|
        {
          type: "tool_result",
          tool_use_id: block.id,
          content: RECORDS.fetch(block.input[:id], "Not found")
        }
      end
      messages << {role: "user", content: results}
    end
  end

  messages = []
  ask(messages, "Will product MUG-7 sell out before a reorder lands?")
  ask(messages, "How about MUG-9? Can both share one order?")
  ```

  ```rust Rust
  // cargo add anthropic schemars serde \
  //   --features anthropic/schemars,serde/derive
  // ...
  #[derive(Deserialize, JsonSchema)]
  struct GetRecord {
      id: String,
  }

  const SYSTEM: &str = "After each tool result, reflect on what it shows \
      and plan your next step before you act.";

  fn get_record(id: &str) -> &'static str {
      match id {
          "MUG-7" => "stock: 140, weekly sales: 45, supplier: SUP-2",
          "MUG-9" => "stock: 300, weekly sales: 30, supplier: SUP-2",
          "SUP-2" => "lead time: 4 weeks, minimum order: 200 units",
          _ => "Not found",
      }
  }

  async fn send(client: &Client, params: &MessageCreateParams) -> anthropic::Result<Message> {
      let response = client.messages().create(params).await?;
      for block in &response.content {
          match block {
              ContentBlock::Thinking(block) if !block.thinking.is_empty() => {
                  println!("[thinking] {}", block.thinking)
              }
              ContentBlock::ToolUse(block) => {
                  let GetRecord { id } = block.parse_input()?;
                  println!("[tool_use] {id}")
              }
              ContentBlock::Text(block) => {
                  println!("[text] {}", block.text)
              }
              _ => {}
          }
      }
      Ok(response)
  }

  async fn ask(
      client: &Client,
      params: &mut MessageCreateParams,
      question: &str,
  ) -> anthropic::Result<()> {
      println!("> {question}");
      params.messages.push(MessageParam::user(question));
      loop {
          let response = send(client, params).await?;
          // Send the response back whole, thinking blocks included
          params.messages.push(response.clone().into());
          if response.stop_reason != Some(StopReason::ToolUse) {
              break;
          }
          let tool_results: Vec<_> = response
              .tool_uses()
              .map(|call| match call.parse_input::<GetRecord>() {
                  Ok(input) => call.result(get_record(&input.id)),
                  Err(error) => call.error_result(error.to_string()),
              })
              .collect();
          params.messages.push(MessageParam::user(tool_results));
      }
      Ok(())
  }

  #[tokio::main]
  async fn main() -> anthropic::Result<()> {
      let client = Client::from_env()?;

      let tool = Tool::for_type::<GetRecord>("get_record")
          .description("Get a product or supplier record by ID.");
      let thinking = ThinkingConfigAdaptive::new().display(ThinkingDisplayMode::Summarized);

      // The params hold the messages of the conversation
      let mut params = MessageCreateParams::builder()
          .model(Model::ClaudeOpus5_6)
          .max_tokens(16_000)
          .messages([])
          .thinking(thinking)
          .system(SYSTEM)
          .add_tool(tool)
          .build();

      ask(
          &client,
          &mut params,
          "Will product MUG-7 sell out before a reorder lands?",
      )
      .await?;
      ask(
          &client,
          &mut params,
          "How about MUG-9? Can both share one order?",
      )
      .await?;
      Ok(())
  }
  ```
</CodeGroup>

```text Output wrap
> Will product MUG-7 sell out before a reorder lands?
...
> How about MUG-9? Can both share one order?
[tool_use] MUG-9
[thinking] 300 units at 30 a week is 10 weeks. Both come from SUP-2, with a 200-unit minimum.
[text] MUG-9 has about 10 weeks of stock. Both come from SUP-2, so they can share an order.
```

Claude doesn’t look up the supplier again, because that result is already in the history. The first response of this turn has no thinking block, and the loop handles that with no special case. Append to the history and don’t edit earlier messages, because [preserved thinking](https://platform.claude.com/docs/en/build-with-claude/preserved-thinking) ties each thinking block to the content that came before it.
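
One way to catch an accidental edit is to keep a snapshot of the history and confirm that the next request starts with it. This is a minimal sketch, assuming plain dictionaries for the messages. The `only_appended` function is a hypothetical helper, not part of the SDK.

```python
import copy


def only_appended(snapshot: list[dict], current: list[dict]) -> bool:
    """Hypothetical helper: True if current starts with snapshot unchanged."""
    return current[: len(snapshot)] == snapshot


# Shortened history: the tool calls and thinking blocks are left out
messages = [
    {"role": "user", "content": "Will product MUG-7 sell out before a reorder lands?"},
    {"role": "assistant", "content": "Yes. MUG-7 sells out in about 3 weeks."},
]

# A deep copy keeps later edits from changing the snapshot too
snapshot = copy.deepcopy(messages)

# Appending a follow-up leaves the earlier messages intact
messages.append({"role": "user", "content": "How about MUG-9?"})
after_append = only_appended(snapshot, messages)

# Rewording an earlier message changes what came before later blocks
messages[0]["content"] = "Will MUG-7 sell out?"
after_edit = only_appended(snapshot, messages)

print(after_append, after_edit)  # True False
```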

## Measure the thinking in each turn

The summaries don’t show what the thinking cost. One turn can span several requests, so add up `usage.output_tokens` and `usage.output_tokens_details.thinking_tokens` across the requests of each turn.

<CodeGroup exclude="shell">
  ```python Python
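  import anthropic
  from anthropic.types import (
      Message,
      MessageParam,
      ToolParam,
      ToolResultBlockParam,
  )

  client = anthropic.Anthropic()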

  RECORDS = {
      "MUG-7": "stock: 140, weekly sales: 45, supplier: SUP-2",
      "MUG-9": "stock: 300, weekly sales: 30, supplier: SUP-2",
      "SUP-2": "lead time: 4 weeks, minimum order: 200 units",
  }

  get_record: ToolParam = {
      "name": "get_record",
      "description": "Get a product or supplier record by ID.",
      "input_schema": {
          "type": "object",
          "properties": {"id": {"type": "string"}},
          "required": ["id"],
      },
  }

  SYSTEM = (
      "After each tool result, reflect on what it shows and "
      "plan your next step before you act."
  )

  messages: list[MessageParam] = []


  def send() -> Message:
      response = client.messages.create(
          model="claude-opus-5-6",
          max_tokens=16000,
          thinking={"type": "adaptive", "display": "summarized"},
          system=SYSTEM,
          tools=[get_record],
          messages=messages,
      )
      for block in response.content:
          match block.type:
              case "thinking" if block.thinking:
                  print(f"[thinking] {block.thinking}")
              case "tool_use":
                  print(f"[tool_use] {block.input['id']}")
              case "text":
                  print(f"[text] {block.text}")
      return response


  def ask(question: str) -> None:
      print(f"> {question}")
      messages.append({"role": "user", "content": question})
      output = thinking = 0
      while True:
          response = send()
          output += response.usage.output_tokens
          if details := response.usage.output_tokens_details:
              thinking += details.thinking_tokens
          # Send the response back whole, thinking blocks included
          messages.append({"role": "assistant", "content": response.content})
          if response.stop_reason != "tool_use":
              break
          results: list[ToolResultBlockParam] = [
              {
                  "type": "tool_result",
                  "tool_use_id": block.id,
                  "content": RECORDS.get(str(block.input["id"]), "Not found"),
              }
              for block in response.content
              if block.type == "tool_use"
          ]
          messages.append({"role": "user", "content": results})
      print(f"Turn: {output} output tokens, {thinking} for thinking")


  ask("Will product MUG-7 sell out before a reorder lands?")
  ask("How about MUG-9? Can both share one order?")
  ```

  ```typescript TypeScript
  import Anthropic from "@anthropic-ai/sdk";

  const client = new Anthropic();

  const records: Record<string, string> = {
    "MUG-7": "stock: 140, weekly sales: 45, supplier: SUP-2",
    "MUG-9": "stock: 300, weekly sales: 30, supplier: SUP-2",
    "SUP-2": "lead time: 4 weeks, minimum order: 200 units"
  };

  const getRecord: Anthropic.Tool = {
    name: "get_record",
    description: "Get a product or supplier record by ID.",
    input_schema: {
      type: "object",
      properties: { id: { type: "string" } },
      required: ["id"]
    }
  };

  const system =
    "After each tool result, reflect on what it shows and " +
    "plan your next step before you act.";

  const messages: Anthropic.MessageParam[] = [];

  async function send(): Promise<Anthropic.Message> {
    const response = await client.messages.create({
      model: "claude-opus-5-6",
      max_tokens: 16000,
      thinking: { type: "adaptive", display: "summarized" },
      system,
      tools: [getRecord],
      messages
    });
    for (const block of response.content) {
      switch (block.type) {
        case "thinking":
          if (block.thinking) {
            console.log(`[thinking] ${block.thinking}`);
          }
          break;
        case "tool_use":
          console.log(`[tool_use] ${(block.input as { id: string }).id}`);
          break;
        case "text":
          console.log(`[text] ${block.text}`);
          break;
      }
    }
    return response;
  }

  async function ask(question: string): Promise<void> {
    console.log(`> ${question}`);
    messages.push({ role: "user", content: question });
    let output = 0;
    let thinking = 0;
    while (true) {
      const response = await send();
      output += response.usage.output_tokens;
      thinking += response.usage.output_tokens_details?.thinking_tokens ?? 0;
      // Send the response back whole, thinking blocks included
      messages.push({ role: "assistant", content: response.content });
      if (response.stop_reason !== "tool_use") {
        break;
      }
      const results: Anthropic.ToolResultBlockParam[] = [];
      for (const block of response.content) {
        if (block.type !== "tool_use") {
          continue;
        }
        const { id } = block.input as { id: string };
        results.push({
          type: "tool_result",
          tool_use_id: block.id,
          content: records[id] ?? "Not found"
        });
      }
      messages.push({ role: "user", content: results });
    }
    console.log(`Turn: ${output} output tokens, ${thinking} for thinking`);
  }

  await ask("Will product MUG-7 sell out before a reorder lands?");
  await ask("How about MUG-9? Can both share one order?");
  ```

  ```csharp C#
  using System.Text.Json;
  using Anthropic;
  using Anthropic.Models.Messages;

  AnthropicClient client = new();

  var records = new Dictionary<string, string>
  {
      ["MUG-7"] = "stock: 140, weekly sales: 45, supplier: SUP-2",
      ["MUG-9"] = "stock: 300, weekly sales: 30, supplier: SUP-2",
      ["SUP-2"] = "lead time: 4 weeks, minimum order: 200 units",
  };

  var getRecord = new Tool
  {
      Name = "get_record",
      Description = "Get a product or supplier record by ID.",
      InputSchema = new InputSchema
      {
          Properties = new Dictionary<string, JsonElement>
          {
              ["id"] = JsonSerializer.SerializeToElement(
                  new { type = "string" }),
          },
          Required = ["id"],
      },
  };

  const string SystemPrompt =
      "After each tool result, reflect on what it shows and "
      + "plan your next step before you act.";

  List<MessageParam> messages = [];

  async Task<Message> Send()
  {
      var response = await client.Messages.Create(new MessageCreateParams
      {
          Model = Model.ClaudeOpus5_6,
          MaxTokens = 16000,
          Thinking = new ThinkingConfigAdaptive
          {
              Display = Display.Summarized,
          },
          System = SystemPrompt,
          Tools = [getRecord],
          Messages = messages,
      });
      foreach (var block in response.Content)
      {
          if (block.TryPickThinking(out var thinking)
              && thinking.Thinking != "")
              Console.WriteLine($"[thinking] {thinking.Thinking}");
          else if (block.TryPickToolUse(out var toolUse))
              Console.WriteLine($"[tool_use] {toolUse.Input["id"]}");
          else if (block.TryPickText(out var text))
              Console.WriteLine($"[text] {text.Text}");
      }
      return response;
  }

  async Task Ask(string question)
  {
      Console.WriteLine($"> {question}");
      messages.Add(new UserMessageParam { Content = question });
      long output = 0, thinking = 0;
      while (true)
      {
          var response = await Send();
          output += response.Usage.OutputTokens;
          thinking +=
              response.Usage.OutputTokensDetails?.ThinkingTokens ?? 0;
          // Send the response back whole, thinking blocks included
          messages.Add(new AssistantMessageParam
          {
              Content = response.Content
                  .Select(block => new ContentBlockParam(block.Json))
                  .ToList(),
          });
          if (response.StopReason != StopReason.ToolUse) break;
          List<ContentBlockParam> results = [];
          foreach (var block in response.Content)
          {
              if (!block.TryPickToolUse(out var toolUse)) continue;
              var id = toolUse.Input["id"].ToString();
              results.Add(new ToolResultBlockParam(toolUse.ID)
              {
                  Content = records.GetValueOrDefault(id, "Not found"),
              });
          }
          messages.Add(new UserMessageParam { Content = results });
      }
      Console.WriteLine(
          $"Turn: {output} output tokens, {thinking} for thinking");
  }

  await Ask("Will product MUG-7 sell out before a reorder lands?");
  await Ask("How about MUG-9? Can both share one order?");
  ```

  ```go Go
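  package main

  import (
  	"context"
  	"encoding/json"
  	"fmt"
  	"log"

  	"github.com/anthropics/anthropic-sdk-go/v2"
  )

  var client = anthropic.NewClient()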

  var records = map[string]string{
  	"MUG-7": "stock: 140, weekly sales: 45, supplier: SUP-2",
  	"MUG-9": "stock: 300, weekly sales: 30, supplier: SUP-2",
  	"SUP-2": "lead time: 4 weeks, minimum order: 200 units",
  }

  var getRecord = anthropic.ToolParam{
  	Name: "get_record",
  	Description: anthropic.String(
  		"Get a product or supplier record by ID.",
  	),
  	InputSchema: anthropic.ToolInputSchemaParam{
  		Properties: map[string]any{
  			"id": map[string]any{"type": "string"},
  		},
  		Required: []string{"id"},
  	},
  }

  const systemPrompt = "After each tool result, reflect on what it shows " +
  	"and plan your next step before you act."

  var messages []anthropic.MessageParam

  func recordID(toolUse anthropic.ToolUseBlock) string {
  	var input struct {
  		ID string `json:"id"`
  	}
  	if err := json.Unmarshal(toolUse.Input, &input); err != nil {
  		log.Fatal(err)
  	}
  	return input.ID
  }

  func send() *anthropic.Message {
  	ctx := context.Background()
  	adaptive := &anthropic.ThinkingConfigAdaptiveParam{
  		Display: anthropic.ThinkingConfigAdaptiveDisplaySummarized,
  	}
  	response, err := client.Messages.New(ctx, anthropic.MessageNewParams{
  		Model:     anthropic.ModelClaudeOpus5_6,
  		MaxTokens: 16000,
  		Thinking: anthropic.ThinkingConfigParamUnion{
  			OfAdaptive: adaptive,
  		},
  		System:   []anthropic.TextBlockParam{{Text: systemPrompt}},
  		Tools:    []anthropic.ToolUnionParam{{OfTool: &getRecord}},
  		Messages: messages,
  	})
  	if err != nil {
  		log.Fatal(err)
  	}
  	for _, block := range response.Content {
  		switch block := block.AsAny().(type) {
  		case anthropic.ThinkingBlock:
  			if block.Thinking != "" {
  				fmt.Println("[thinking]", block.Thinking)
  			}
  		case anthropic.ToolUseBlock:
  			fmt.Println("[tool_use]", recordID(block))
  		case anthropic.TextBlock:
  			fmt.Println("[text]", block.Text)
  		}
  	}
  	return response
  }

  func ask(question string) {
  	fmt.Println(">", question)
  	messages = append(
  		messages,
  		anthropic.NewUserMessage(anthropic.NewTextBlock(question)),
  	)
  	var output, thinking int64
  	for {
  		response := send()
  		output += response.Usage.OutputTokens
  		thinking += response.Usage.OutputTokensDetails.ThinkingTokens
  		// Send the response back whole, thinking blocks included
  		messages = append(messages, response.ToParam())
  		if response.StopReason != anthropic.StopReasonToolUse {
  			break
  		}
  		var results []anthropic.ContentBlockParamUnion
  		for _, block := range response.Content {
  			if toolUse, ok := block.AsAny().(anthropic.ToolUseBlock); ok {
  				record, found := records[recordID(toolUse)]
  				if !found {
  					record = "Not found"
  				}
  				results = append(results, anthropic.NewToolResultBlock(
  					toolUse.ID, record, false,
  				))
  			}
  		}
  		messages = append(messages, anthropic.NewUserMessage(results...))
  	}
  	fmt.Printf(
  		"Turn: %d output tokens, %d for thinking\n", output, thinking,
  	)
  }

  func main() {
  	ask("Will product MUG-7 sell out before a reorder lands?")
  	ask("How about MUG-9? Can both share one order?")
  }
  ```

  ```java Java
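  import com.anthropic.client.AnthropicClient;
  import com.anthropic.client.okhttp.AnthropicOkHttpClient;
  import com.anthropic.core.JsonValue;
  import com.anthropic.models.messages.*;
  import java.util.ArrayList;
  import java.util.List;
  import java.util.Map;

  final AnthropicClient client = AnthropicOkHttpClient.fromEnv();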

  final Map<String, String> records = Map.of(
      "MUG-7", "stock: 140, weekly sales: 45, supplier: SUP-2",
      "MUG-9", "stock: 300, weekly sales: 30, supplier: SUP-2",
      "SUP-2", "lead time: 4 weeks, minimum order: 200 units");

  final Tool getRecord = Tool.builder()
      .name("get_record")
      .description("Get a product or supplier record by ID.")
      .inputSchema(Tool.InputSchema.builder()
          .properties(
              JsonValue.from(Map.of("id", Map.of("type", "string"))))
          .required(List.of("id"))
          .build())
      .build();

  // The builder holds the messages of the conversation
  final MessageCreateParams.Builder params = MessageCreateParams.builder()
      .model(Model.CLAUDE_OPUS_5_6)
      .maxTokens(16000L)
      .thinking(ThinkingConfigAdaptive.builder()
          .display(ThinkingConfigAdaptive.Display.SUMMARIZED)
          .build())
      .system("After each tool result, reflect on what it shows and "
          + "plan your next step before you act.")
      .addTool(getRecord);

  String recordId(ToolUseBlock toolUse) {
      return String.valueOf(toolUse._input().convert(Map.class).get("id"));
  }

  Message send() {
      Message response = client.messages().create(params.build());
      for (var block : response.content()) {
          block.thinking()
              .filter(thinking -> !thinking.thinking().isEmpty())
              .ifPresent(thinking ->
                  IO.println("[thinking] " + thinking.thinking()));
          block.toolUse()
              .ifPresent(call -> IO.println("[tool_use] " + recordId(call)));
          block.text()
              .ifPresent(text -> IO.println("[text] " + text.text()));
      }
      return response;
  }

  void ask(String question) {
      IO.println("> " + question);
      params.addUserMessage(question);
      long output = 0, thinking = 0;
      while (true) {
          Message response = send();
          output += response.usage().outputTokens();
          thinking += response.usage().outputTokensDetails()
              .map(details -> details.thinkingTokens())
              .orElse(0L);
          // Send the response back whole, thinking blocks included
          params.addMessage(response);
          if (!StopReason.TOOL_USE.equals(
                  response.stopReason().orElse(null))) {
              break;
          }
          List<ContentBlockParam> results = new ArrayList<>();
          for (var block : response.content()) {
              block.toolUse().ifPresent(toolUse -> results.add(
                  ContentBlockParam.ofToolResult(
                      ToolResultBlockParam.builder()
                          .toolUseId(toolUse.id())
                          .content(records.getOrDefault(
                              recordId(toolUse), "Not found"))
                          .build())));
          }
          params.addUserMessageOfContentBlockParams(results);
      }
      IO.println("Turn: " + output + " output tokens, "
          + thinking + " for thinking");
  }

  void main() {
      ask("Will product MUG-7 sell out before a reorder lands?");
      ask("How about MUG-9? Can both share one order?");
  }
  ```

  ```php PHP
  $client = new Client();

  const RECORDS = [
      'MUG-7' => 'stock: 140, weekly sales: 45, supplier: SUP-2',
      'MUG-9' => 'stock: 300, weekly sales: 30, supplier: SUP-2',
      'SUP-2' => 'lead time: 4 weeks, minimum order: 200 units',
  ];

  const GET_RECORD = [
      'name' => 'get_record',
      'description' => 'Get a product or supplier record by ID.',
      'inputSchema' => [
          'type' => 'object',
          'properties' => ['id' => ['type' => 'string']],
          'required' => ['id'],
      ],
  ];

  const SYSTEM = 'After each tool result, reflect on what it shows and '
      . 'plan your next step before you act.';

  $messages = [];

  /** @param list<UserMessageParam|AssistantMessageParam> $messages */
  function send(Client $client, array $messages): Message
  {
      $response = $client->messages->create(
          model: Model::CLAUDE_OPUS_5_6,
          maxTokens: 16000,
          thinking: ['type' => 'adaptive', 'display' => 'summarized'],
          system: SYSTEM,
          tools: [GET_RECORD],
          messages: $messages,
      );
      foreach ($response->content as $block) {
          switch (true) {
              case $block instanceof \Anthropic\Messages\ThinkingBlock:
                  if ($block->thinking !== '') {
                      echo "[thinking] {$block->thinking}\n";
                  }
                  break;
              case $block instanceof \Anthropic\Messages\ToolUseBlock:
                  /** @var array{id: string} $input */
                  $input = $block->input;
                  echo "[tool_use] {$input['id']}\n";
                  break;
              case $block instanceof \Anthropic\Messages\TextBlock:
                  echo "[text] {$block->text}\n";
                  break;
          }
      }

      return $response;
  }

  /** @param list<UserMessageParam|AssistantMessageParam> $messages */
  function ask(Client $client, array &$messages, string $question): void
  {
      echo "> {$question}\n";
      $messages[] = UserMessageParam::with(content: $question);
      $output = $thinking = 0;
      while (true) {
          $response = send($client, $messages);
          $output += $response->usage->outputTokens;
          $details = $response->usage->outputTokensDetails;
          $thinking += $details === null ? 0 : $details->thinkingTokens;
          // Send the response back whole, thinking blocks included
          $messages[] = AssistantMessageParam::fromArray([
              'content' => $response->content,
          ]);
          if ($response->stopReason !== 'tool_use') {
              break;
          }
          $results = [];
          foreach ($response->content as $block) {
              if ($block instanceof \Anthropic\Messages\ToolUseBlock) {
                  /** @var array{id: string} $input */
                  $input = $block->input;
                  $results[] = ToolResultBlockParam::with(
                      toolUseID: $block->id,
                      content: RECORDS[$input['id']] ?? 'Not found',
                  );
              }
          }
          $messages[] = UserMessageParam::with(content: $results);
      }
      echo "Turn: {$output} output tokens, {$thinking} for thinking\n";
  }

  ask(
      $client,
      $messages,
      'Will product MUG-7 sell out before a reorder lands?',
  );
  ask($client, $messages, 'How about MUG-9? Can both share one order?');
  ```

  ```ruby Ruby
  require "anthropic"

  CLIENT = Anthropic::Client.new

  RECORDS = {
    "MUG-7" => "stock: 140, weekly sales: 45, supplier: SUP-2",
    "MUG-9" => "stock: 300, weekly sales: 30, supplier: SUP-2",
    "SUP-2" => "lead time: 4 weeks, minimum order: 200 units"
  }

  GET_RECORD = {
    name: "get_record",
    description: "Get a product or supplier record by ID.",
    input_schema: {
      type: "object",
      properties: {id: {type: "string"}},
      required: ["id"]
    }
  }

  SYSTEM = "After each tool result, reflect on what it shows and " \
    "plan your next step before you act."

  def send_request(messages)
    response = CLIENT.messages.create(
      model: Anthropic::Model::CLAUDE_OPUS_5_6,
      max_tokens: 16_000,
      thinking: {type: :adaptive, display: :summarized},
      system_: SYSTEM,
      tools: [GET_RECORD],
      messages: messages
    )
    response.content.each do |block|
      case block
      when Anthropic::Models::ThinkingBlock
        puts "[thinking] #{block.thinking}" unless block.thinking.empty?
      when Anthropic::Models::ToolUseBlock
        puts "[tool_use] #{block.input[:id]}"
      when Anthropic::Models::TextBlock
        puts "[text] #{block.text}"
      end
    end
    response
  end

  def ask(messages, question)
    puts "> #{question}"
    messages << {role: "user", content: question}
    output = thinking = 0
    loop do
      response = send_request(messages)
      output += response.usage.output_tokens
      thinking += response.usage.output_tokens_details&.thinking_tokens || 0
      # Send the response back whole, thinking blocks included
      messages << {role: "assistant", content: response.content}
      break unless response.stop_reason == :tool_use

      calls = response.content.grep(Anthropic::Models::ToolUseBlock)
      results = calls.map do |block|
        {
          type: "tool_result",
          tool_use_id: block.id,
          content: RECORDS.fetch(block.input[:id], "Not found")
        }
      end
      messages << {role: "user", content: results}
    end
    puts "Turn: #{output} output tokens, #{thinking} for thinking"
  end

  messages = []
  ask(messages, "Will product MUG-7 sell out before a reorder lands?")
  ask(messages, "How about MUG-9? Can both share one order?")
  ```

  ```rust Rust
  // cargo add anthropic schemars serde \
  //   --features anthropic/schemars,serde/derive
  // ...
  #[derive(Deserialize, JsonSchema)]
  struct GetRecord {
      id: String,
  }

  const SYSTEM: &str = "After each tool result, reflect on what it shows \
      and plan your next step before you act.";

  fn get_record(id: &str) -> &'static str {
      match id {
          "MUG-7" => "stock: 140, weekly sales: 45, supplier: SUP-2",
          "MUG-9" => "stock: 300, weekly sales: 30, supplier: SUP-2",
          "SUP-2" => "lead time: 4 weeks, minimum order: 200 units",
          _ => "Not found",
      }
  }

  async fn send(client: &Client, params: &MessageCreateParams) -> anthropic::Result<Message> {
      let response = client.messages().create(params).await?;
      for block in &response.content {
          match block {
              ContentBlock::Thinking(block) if !block.thinking.is_empty() => {
                  println!("[thinking] {}", block.thinking)
              }
              ContentBlock::ToolUse(block) => {
                  let GetRecord { id } = block.parse_input()?;
                  println!("[tool_use] {id}")
              }
              ContentBlock::Text(block) => {
                  println!("[text] {}", block.text)
              }
              _ => {}
          }
      }
      Ok(response)
  }

  async fn ask(
      client: &Client,
      params: &mut MessageCreateParams,
      question: &str,
  ) -> anthropic::Result<()> {
      println!("> {question}");
      params.messages.push(MessageParam::user(question));
      let (mut output, mut thinking) = (0, 0);
      loop {
          let response = send(client, params).await?;
          output += response.usage.output_tokens;
          if let Some(details) = &response.usage.output_tokens_details {
              thinking += details.thinking_tokens;
          }
          // Send the response back whole, thinking blocks included
          params.messages.push(response.clone().into());
          if response.stop_reason != Some(StopReason::ToolUse) {
              break;
          }
          let tool_results: Vec<_> = response
              .tool_uses()
              .map(|call| match call.parse_input::<GetRecord>() {
                  Ok(input) => call.result(get_record(&input.id)),
                  Err(error) => call.error_result(error.to_string()),
              })
              .collect();
          params.messages.push(MessageParam::user(tool_results));
      }
      println!("Turn: {output} output tokens, {thinking} for thinking");
      Ok(())
  }

  #[tokio::main]
  async fn main() -> anthropic::Result<()> {
      let client = Client::from_env()?;

      let tool = Tool::for_type::<GetRecord>("get_record")
          .description("Get a product or supplier record by ID.");
      let thinking = ThinkingConfigAdaptive::new().display(ThinkingDisplayMode::Summarized);

      // The params hold the messages of the conversation
      let mut params = MessageCreateParams::builder()
          .model(Model::ClaudeOpus5_6)
          .max_tokens(16_000)
          .messages([])
          .thinking(thinking)
          .system(SYSTEM)
          .add_tool(tool)
          .build();

      ask(
          &client,
          &mut params,
          "Will product MUG-7 sell out before a reorder lands?",
      )
      .await?;
      ask(
          &client,
          &mut params,
          "How about MUG-9? Can both share one order?",
      )
      .await?;
      Ok(())
  }
  ```
</CodeGroup>

```text Output wrap
> Will product MUG-7 sell out before a reorder lands?
...
Turn: 595 output tokens, 99 for thinking
> How about MUG-9? Can both share one order?
...
Turn: 733 output tokens, 148 for thinking
```

These counts come from one run on Claude Opus 5.5, so expect your own counts to differ. Thinking tokens are part of the output total, not added on top of it, and the thinking returns as input on later requests. To change how much Claude thinks, adjust [effort](https://platform.claude.com/docs/en/build-with-claude/effort) and compare the counts.
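
Because thinking is a subset of the output, its share of a turn is one way to compare runs. This small sketch uses the counts from the run above. The `split_output` helper is hypothetical.

```python
# Hypothetical helper for comparing turns
def split_output(output: int, thinking: int) -> tuple[int, float]:
    """Return the non-thinking tokens and the share spent on thinking."""
    share = thinking / output if output else 0.0
    # Subtract, because the output total already includes the thinking
    return output - thinking, share


# (output tokens, thinking tokens) for each turn of the sample run
for output, thinking in [(595, 99), (733, 148)]:
    rest, share = split_output(output, thinking)
    print(f"{rest} other tokens, {share:.0%} thinking")
# 496 other tokens, 17% thinking
# 585 other tokens, 20% thinking
```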

## What you built

The loop has the three habits that every agent with thinking needs: read blocks by type, send each response back whole, and only add to the history. Before production, handle the other [stop reasons](https://platform.claude.com/docs/en/build-with-claude/handling-stop-reasons), such as `max_tokens`, and limit the number of requests in a turn. The [tool runner](https://platform.claude.com/docs/en/agents-and-tools/tool-use/tool-runner) runs the same loop for you.
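
Those two safeguards could look like the following minimal sketch. It assumes responses are plain dictionaries and swaps the API call for scripted replies, so it runs offline. The `run_turn` function, the cap of 10 requests, and raising an error on `max_tokens` are illustrative choices, not requirements of the API.

```python
from collections.abc import Callable

RECORDS = {"MUG-9": "stock: 300, weekly sales: 30, supplier: SUP-2"}


# Hypothetical helper; the cap of 10 requests is an assumption
def run_turn(
    messages: list[dict],
    send: Callable[[list[dict]], dict],
    max_requests: int = 10,
) -> str:
    """Run one turn and return its final stop reason."""
    for _ in range(max_requests):
        response = send(messages)
        stop_reason = response["stop_reason"]
        if stop_reason == "max_tokens":
            # Keep the cut-off response out of the history
            raise RuntimeError("Response was cut off at max_tokens")
        # Send the response back whole, thinking blocks included
        messages.append({"role": "assistant", "content": response["content"]})
        if stop_reason != "tool_use":
            return stop_reason
        results = [
            {
                "type": "tool_result",
                "tool_use_id": block["id"],
                "content": RECORDS.get(block["input"]["id"], "Not found"),
            }
            for block in response["content"]
            if block["type"] == "tool_use"
        ]
        messages.append({"role": "user", "content": results})
    raise RuntimeError(f"Turn still running after {max_requests} requests")


# Made-up replies that stand in for the API
tool_call = {
    "stop_reason": "tool_use",
    "content": [{"type": "tool_use", "id": "t1", "input": {"id": "MUG-9"}}],
}
answer = {
    "stop_reason": "end_turn",
    "content": [{"type": "text", "text": "About 10 weeks of stock."}],
}
replies = iter([tool_call, answer])
messages = [{"role": "user", "content": "How about MUG-9?"}]
print(run_turn(messages, lambda _: next(replies)))  # end_turn
```

A cut-off response may end in an incomplete tool call, so the sketch leaves it out of the history. You could then retry the same request with a higher `max_tokens`.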