---
title: Comparing effort levels
url: https://platform.claude.com/docs/en/build-with-claude/thinking/examples/comparing-effort-levels
description: Send one prompt at every effort level and compare tokens and time.
featureMetadata:
  status: stable
  zdr:
    eligibility: eligible
    note: Restrictions apply to [Covered Models](https://platform.claude.com/docs/en/manage-claude/api-and-data-retention#model-specific-data-retention-requirements).
  supportedModels:
    - claude-fable-5-2
    - claude-mythos-5-2
    - claude-fable-5-1
    - claude-mythos-5-1
    - claude-fable-5
    - claude-mythos-5
    - claude-mythos-preview
    - claude-opus-5-6
    - claude-opus-5-5
    - claude-opus-5
    - claude-sonnet-5-6
    - claude-sonnet-5-5
    - claude-sonnet-5
    - claude-haiku-5-5
    - claude-opus-4-8
    - claude-opus-4-7
    - claude-opus-4-6
    - claude-sonnet-4-6
    - claude-opus-4-5-20251101
  supportedPlatforms:
    Claude API: stable
    Amazon Bedrock: stable
    Amazon Bedrock (bedrock-runtime): stable
    Claude Platform on AWS: stable
    Claude Models on Google Cloud (Anthropic managed): stable
    Claude Models on Google Cloud (Google managed): stable
    Microsoft Foundry: stable
---

[Effort](https://platform.claude.com/docs/en/build-with-claude/effort) sets how many tokens Claude spends on a response, and each model calibrates the levels differently. Run a sweep across the levels when you adopt a model or tune effort for one type of request. Replace the sample prompt with real requests from your app, and read the answers as well as the counts: tokens and time show cost, not quality.
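
One way to collect real requests is to sample them from a log. This is a minimal sketch, assuming your app writes JSON Lines records with a `prompt` field. The field name and the `sample_prompts` helper are hypothetical.

```python
import json
import random


def sample_prompts(lines, count, seed=0):
    """Hypothetical helper: pick up to `count` distinct prompts from JSON Lines."""
    # Assumption: every non-blank line is a JSON object with a "prompt" field.
    prompts = [json.loads(line)["prompt"] for line in lines if line.strip()]
    # Drop duplicates while keeping the original order.
    unique = list(dict.fromkeys(prompts))
    # A fixed seed returns the same sample for the same input.
    return random.Random(seed).sample(unique, min(count, len(unique)))
```

Pass an open file as `lines`. Keeping the seed fixed lets you compare models on the same prompts.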

## Loop over the levels

The program sends the same prompt once per level, changing only `effort`, and prints the output tokens, thinking tokens, and elapsed seconds for each request.

<CodeGroup exclude="shell">
  ```python Python
  import time

  import anthropic

  client = anthropic.Anthropic()

  prompt = (
      "A team of 6 engineers runs a monolith with 40 deploys a "
      "week. Should they split it into microservices? Give a "
      "recommendation in under 200 words."
  )

  for effort in ("low", "medium", "high", "xhigh", "max"):
      started = time.monotonic()
      response = client.messages.create(
          model="claude-opus-5-6",
          max_tokens=16000,
          output_config={"effort": effort},
          messages=[{"role": "user", "content": prompt}],
      )
      seconds = time.monotonic() - started
      # Count 0 thinking tokens when the usage breakdown is absent.
      details = response.usage.output_tokens_details
      thinking = details.thinking_tokens if details else 0
      output = response.usage.output_tokens
      print(f"{effort}: {output} output, {thinking} thinking, {seconds:.1f}s")
  ```

  ```typescript TypeScript
  import Anthropic from "@anthropic-ai/sdk";

  const client = new Anthropic();

  const prompt =
    "A team of 6 engineers runs a monolith with 40 deploys a " +
    "week. Should they split it into microservices? Give a " +
    "recommendation in under 200 words.";

  for (const effort of ["low", "medium", "high", "xhigh", "max"] as const) {
    const started = Date.now();
    const response = await client.messages.create({
      model: "claude-opus-5-6",
      max_tokens: 16000,
      output_config: { effort },
      messages: [{ role: "user", content: prompt }]
    });
    const seconds = ((Date.now() - started) / 1000).toFixed(1);
    // Count 0 thinking tokens when the usage breakdown is absent.
    const details = response.usage.output_tokens_details;
    const thinking = details?.thinking_tokens ?? 0;
    const output = response.usage.output_tokens;
    console.log(`${effort}: ${output} output, ${thinking} thinking, ${seconds}s`);
  }
  ```

  ```csharp C#
  using System.Diagnostics;
  using Anthropic;
  using Anthropic.Models.Messages;

  AnthropicClient client = new();

  var prompt =
      "A team of 6 engineers runs a monolith with 40 deploys a "
      + "week. Should they split it into microservices? Give a "
      + "recommendation in under 200 words.";

  Effort[] levels =
      [Effort.Low, Effort.Medium, Effort.High, Effort.Xhigh, Effort.Max];

  foreach (var effort in levels)
  {
      var timer = Stopwatch.StartNew();
      var response = await client.Messages.Create(new MessageCreateParams
      {
          Model = Model.ClaudeOpus5_6,
          MaxTokens = 16000,
          OutputConfig = new OutputConfig { Effort = effort },
          Messages = [new UserMessageParam { Content = prompt }],
      });
      var seconds = timer.Elapsed.TotalSeconds;
      var details = response.Usage.OutputTokensDetails;
      var thinking = details?.ThinkingTokens ?? 0;
      var output = response.Usage.OutputTokens;
      var name = effort.ToString().ToLower();
      Console.WriteLine(
          $"{name}: {output} output, {thinking} thinking, {seconds:F1}s");
  }
  ```

  ```go Go
  package main

  import (
  	"context"
  	"fmt"
  	"log"
  	"time"

  	"github.com/anthropics/anthropic-sdk-go/v2"
  )

  func main() {
  	client := anthropic.NewClient()

  	prompt := "A team of 6 engineers runs a monolith with 40 deploys a " +
  		"week. Should they split it into microservices? Give a " +
  		"recommendation in under 200 words."

  	levels := []anthropic.OutputConfigEffort{
  		"low", "medium", "high", "xhigh", "max",
  	}

  	for _, effort := range levels {
  		started := time.Now()
  		params := anthropic.MessageNewParams{
  			Model:        anthropic.ModelClaudeOpus5_6,
  			MaxTokens:    16000,
  			OutputConfig: anthropic.OutputConfigParam{Effort: effort},
  			Messages: []anthropic.MessageParam{
  				anthropic.NewUserMessage(anthropic.NewTextBlock(prompt)),
  			},
  		}
  		response, err := client.Messages.New(context.Background(), params)
  		if err != nil {
  			log.Fatal(err)
  		}
  		fmt.Printf("%s: %d output, %d thinking, %.1fs\n",
  			effort,
  			response.Usage.OutputTokens,
  			response.Usage.OutputTokensDetails.ThinkingTokens,
  			time.Since(started).Seconds(),
  		)
  	}
  }
  ```

  ```java Java
  import com.anthropic.client.AnthropicClient;
  import com.anthropic.client.okhttp.AnthropicOkHttpClient;
  import com.anthropic.models.messages.Message;
  import com.anthropic.models.messages.MessageCreateParams;
  import com.anthropic.models.messages.Model;
  import com.anthropic.models.messages.OutputConfig;
  import java.util.List;

  // Compact source file: `void main()` and `IO.println` need Java 25 or later.
  void main() {
      AnthropicClient client = AnthropicOkHttpClient.fromEnv();

      String prompt = "A team of 6 engineers runs a monolith with 40 "
          + "deploys a week. Should they split it into microservices? "
          + "Give a recommendation in under 200 words.";

      var levels = List.of("low", "medium", "high", "xhigh", "max");
      for (String effort : levels) {
          long started = System.nanoTime();
          var params = MessageCreateParams.builder()
              .model(Model.CLAUDE_OPUS_5_6)
              .maxTokens(16000L)
              .outputConfig(OutputConfig.builder()
                  .effort(OutputConfig.Effort.of(effort))
                  .build())
              .addUserMessage(prompt)
              .build();
          Message response = client.messages().create(params);
          double seconds = (System.nanoTime() - started) / 1e9;
          long thinking = response.usage().outputTokensDetails()
              .map(details -> details.thinkingTokens())
              .orElse(0L);
          long output = response.usage().outputTokens();
          IO.println("%s: %d output, %d thinking, %.1fs"
              .formatted(effort, output, thinking, seconds));
      }
  }
  ```

  ```php PHP
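  <?php

  require __DIR__ . '/vendor/autoload.php';

  use Anthropic\Client;
  use Anthropic\Messages\Model;

  $client = new Client();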

  $prompt = 'A team of 6 engineers runs a monolith with 40 deploys a '
      . 'week. Should they split it into microservices? Give a '
      . 'recommendation in under 200 words.';

  foreach (['low', 'medium', 'high', 'xhigh', 'max'] as $effort) {
      $started = microtime(true);
      $response = $client->messages->create(
          model: Model::CLAUDE_OPUS_5_6,
          maxTokens: 16000,
          outputConfig: ['effort' => $effort],
          messages: [['role' => 'user', 'content' => $prompt]],
      );
      $seconds = microtime(true) - $started;
      $details = $response->usage->outputTokensDetails;
      $thinking = $details === null ? 0 : $details->thinkingTokens;
      $output = $response->usage->outputTokens;
      printf(
          "%s: %d output, %d thinking, %.1fs\n",
          $effort,
          $output,
          $thinking,
          $seconds,
      );
  }
  ```

  ```ruby Ruby
  require "anthropic"

  client = Anthropic::Client.new

  prompt = "A team of 6 engineers runs a monolith with 40 deploys a " \
    "week. Should they split it into microservices? Give a " \
    "recommendation in under 200 words."

  %i[low medium high xhigh max].each do |effort|
    started = Process.clock_gettime(Process::CLOCK_MONOTONIC)
    response = client.messages.create(
      model: Anthropic::Model::CLAUDE_OPUS_5_6,
      max_tokens: 16_000,
      output_config: {effort: effort},
      messages: [{role: "user", content: prompt}]
    )
    seconds = Process.clock_gettime(Process::CLOCK_MONOTONIC) - started
    thinking = response.usage.output_tokens_details&.thinking_tokens || 0
    output = response.usage.output_tokens
    puts "#{effort}: #{output} output, " \
      "#{thinking} thinking, #{seconds.round(1)}s"
  end
  ```

  ```rust Rust
  use std::time::Instant;

  let client = Client::from_env()?;

  let prompt = "A team of 6 engineers runs a monolith with 40 \
      deploys a week. Should they split it into microservices? \
      Give a recommendation in under 200 words.";

  use EffortLevel::{High, Low, Max, Medium, XHigh};
  for effort in [Low, Medium, High, XHigh, Max] {
      let started = Instant::now();
      let params = MessageCreateParams::builder()
          .model(Model::ClaudeOpus5_6)
          .max_tokens(16_000)
          .output_config(OutputConfig::new().effort(effort.clone()))
          .messages([MessageParam::user(prompt)])
          .build();
      let response = client.messages().create(params).await?;
      let seconds = started.elapsed().as_secs_f64();
      let details = response.usage.output_tokens_details;
      let thinking = details.map_or(0, |details| details.thinking_tokens);
      let output = response.usage.output_tokens;
      println!(
          "{effort}: {output} output, \
           {thinking} thinking, {seconds:.1}s"
      );
  }
  ```
</CodeGroup>
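
The loop prints only counts for a single prompt. To sweep many prompts and keep the answers for review, you could wrap the same request in a function. This is a minimal sketch: the `sweep` helper and the record keys are hypothetical, and the request fields match the Python example.

```python
import time

LEVELS = ("low", "medium", "high", "xhigh", "max")


def sweep(client, prompts, levels=LEVELS, model="claude-opus-5-6"):
    """Hypothetical helper: return one record per (prompt, effort) pair."""
    records = []
    for prompt in prompts:
        for effort in levels:
            started = time.monotonic()
            response = client.messages.create(
                model=model,
                max_tokens=16000,
                output_config={"effort": effort},
                messages=[{"role": "user", "content": prompt}],
            )
            seconds = time.monotonic() - started
            details = response.usage.output_tokens_details
            # Join the text blocks only, skipping thinking blocks.
            answer = "".join(
                block.text for block in response.content if block.type == "text"
            )
            # The record keys below are illustrative names, not API fields.
            records.append(
                {
                    "prompt": prompt,
                    "effort": effort,
                    "output": response.usage.output_tokens,
                    "thinking": details.thinking_tokens if details else 0,
                    "seconds": seconds,
                    "answer": answer,
                    # True when the response stopped at the max_tokens limit.
                    "truncated": response.stop_reason == "max_tokens",
                }
            )
    return records
```

Call it as `sweep(anthropic.Anthropic(), prompts)`, and pass a shorter `levels` tuple for a model that lacks some levels. Check `truncated` before you compare counts, because a response cut off at `max_tokens` understates what that level would have spent.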

## Result

Each cell shows the range across three runs on Claude Opus 5.5. The code names `claude-opus-5-6`, and your counts depend on the prompt and the model, so expect different numbers.

| Level | Output tokens | Thinking tokens |
| ----- | ----- | ----- |
| `low` | 468–495 | 14–16 |
| `medium` | 540–569 | 77–97 |
| `high` | 450–578 | 19–116 |
| `xhigh` | 655–722 | 234–275 |
| `max` | 3,352–6,835 | 2,958–6,427 |
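
You can estimate the visible reply length from this table. The sketch below makes two assumptions: output tokens include thinking tokens, and the smallest output count in a row came from the same run as the smallest thinking count (likewise for the largest). The table does not pair the runs, so treat the results as approximate.

```python
# Level: ((min output, max output), (min thinking, max thinking)), from the table.
ranges = {
    "low": ((468, 495), (14, 16)),
    "medium": ((540, 569), (77, 97)),
    "high": ((450, 578), (19, 116)),
    "xhigh": ((655, 722), (234, 275)),
    "max": ((3352, 6835), (2958, 6427)),
}

# Assumption: visible = output - thinking, pairing min with min and max with max.
visible = {
    level: (output[0] - thinking[0], output[1] - thinking[1])
    for level, (output, thinking) in ranges.items()
}
estimates = [count for pair in visible.values() for count in pair]
print(min(estimates), max(estimates))  # 394 479

# Output tokens at max relative to xhigh, using the same pairing.
ratio = tuple(
    round(top / below, 1)
    for top, below in zip(ranges["max"][0], ranges["xhigh"][0])
)
print(ratio)  # (5.1, 9.5)
```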

## What you’ll notice

* **Thinking carries the difference:** The visible reply stayed at about 400–480 tokens at every level, because the prompt set its length.
* **Runs vary:** One run at `high` used 19 thinking tokens, fewer than any run at `medium` (77–97). Use many prompts and compare averages.
* **The top level costs much more:** `max` used about 5–10 times the output tokens of `xhigh` here. Use it only where you measure a gain in answer quality.
* **Levels differ by model:** Remove any level that your model doesn't support. The Effort page lists the [models that support `max` and `xhigh`](https://platform.claude.com/docs/en/build-with-claude/effort#models-that-support-max-and-xhigh).
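
Comparing averages and requiring a measured gain can be sketched as two small functions. This assumes you keep one record per request with hypothetical `effort`, `output`, and `score` keys, where `score` is your own quality rating. The helper names and the tolerance rule are also hypothetical, and they are only one reasonable way to choose.

```python
from collections import defaultdict
from statistics import mean

# Ordered from lowest to highest effort.
LEVELS = ("low", "medium", "high", "xhigh", "max")


def average_by_level(records):
    """Hypothetical helper: mean output tokens and mean score per level."""
    # Assumption: each record has "effort", "output", and "score" keys.
    grouped = defaultdict(list)
    for record in records:
        grouped[record["effort"]].append(record)
    return {
        effort: {
            "output": mean(row["output"] for row in rows),
            "score": mean(row["score"] for row in rows),
        }
        for effort, rows in grouped.items()
    }


def lowest_good_level(averages, tolerance):
    """Hypothetical rule: lowest level within `tolerance` (>= 0) of the best score."""
    best = max(row["score"] for row in averages.values())
    # Levels with no records, such as ones the model lacks, are skipped.
    return next(
        effort
        for effort in LEVELS
        if effort in averages and averages[effort]["score"] >= best - tolerance
    )
```

With `tolerance=0`, the rule returns the lowest level that ties the best mean score. A larger tolerance accepts a small drop in score so that a lower level can win.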