---
title: Reading the requests of a Messages API tool loop
url: https://platform.claude.com/docs/en/build-with-claude/thinking/examples/reading-the-requests-of-a-tool-loop
description: Follow the two requests and responses behind one tool call, field by field.
featureMetadata:
  status: stable
  zdr:
    eligibility: eligible
    note: Restrictions apply to [Covered Models](https://platform.claude.com/docs/en/manage-claude/api-and-data-retention#model-specific-data-retention-requirements).
  supportedModels:
    - claude-fable-5-2
    - claude-mythos-5-2
    - claude-fable-5-1
    - claude-mythos-5-1
    - claude-fable-5
    - claude-mythos-5
    - claude-mythos-preview
    - claude-opus-5-6
    - claude-opus-5-5
    - claude-opus-5
    - claude-sonnet-5-6
    - claude-sonnet-5-5
    - claude-sonnet-5
    - claude-haiku-5-5
    - claude-haiku-4-5-20251001
    - claude-opus-4-8
    - claude-opus-4-7
    - claude-opus-4-6
    - claude-sonnet-4-6
    - claude-opus-4-5-20251101
  supportedPlatforms:
    Claude API: stable
    Amazon Bedrock: stable
    Amazon Bedrock (bedrock-runtime): stable
    Claude Platform on AWS: stable
    Claude Models on Google Cloud (Anthropic managed): stable
    Claude Models on Google Cloud (Google managed): stable
    Microsoft Foundry: stable
---

The [Messages API](https://platform.claude.com/docs/en/build-with-claude/working-with-messages) takes a conversation and returns Claude’s next message. When Claude calls a tool, one answer takes two requests, and your code builds the second request from the first response. Use these request and response bodies as a reference when you call the API without an SDK or debug what your code sends.

## The first request and the tool call

The request defines the tool in `tools` and asks the question in `messages`.

```json Request
{
  "model": "claude-opus-5-6",
  "max_tokens": 4096,
  "tools": [
    {
      "name": "get_weather",
      "description": "Get the weather forecast for a city.",
      "input_schema": {
        "type": "object",
        "properties": { "city": { "type": "string" } },
        "required": ["city"]
      }
    }
  ],
  "messages": [{ "role": "user", "content": "What should I pack for Lands End today?" }]
}
```
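
A minimal sketch of sending this body without an SDK, using only the Python standard library. The endpoint URL, the three headers, the version string, and the `ANTHROPIC_API_KEY` variable are for the Claude API, and other platforms differ. `build_http_request` and `send` are hypothetical helpers.

```python
import json
import os
import urllib.request

# The Claude API endpoint and version header value.
API_URL = "https://api.anthropic.com/v1/messages"
API_VERSION = "2026-10-21"


def build_http_request(body, api_key):
    """Hypothetical helper: wrap a request body in an HTTP POST."""
    return urllib.request.Request(
        API_URL,
        data=json.dumps(body).encode("utf-8"),
        # Header names for the Claude API.
        headers={
            "x-api-key": api_key,
            "anthropic-version": API_VERSION,
            "content-type": "application/json",
        },
        method="POST",
    )


def send(body):
    """Hypothetical helper: send the body and parse the JSON response."""
    # The key is read from this environment variable.
    request = build_http_request(body, os.environ["ANTHROPIC_API_KEY"])
    with urllib.request.urlopen(request) as response:
        return json.load(response)


first_request = {
    "model": "claude-opus-5-6",
    "max_tokens": 4096,
    "tools": [
        {
            "name": "get_weather",
            "description": "Get the weather forecast for a city.",
            "input_schema": {
                "type": "object",
                "properties": {"city": {"type": "string"}},
                "required": ["city"],
            },
        }
    ],
    "messages": [{"role": "user", "content": "What should I pack for Lands End today?"}],
}

# Build the request without sending it, so you can inspect it first.
prepared = build_http_request(first_request, "placeholder-key")
print(prepared.get_method(), prepared.full_url)
# POST https://api.anthropic.com/v1/messages
```

Keeping the build step separate from the send step lets you log `prepared.data`, the exact bytes your code would send.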

Claude thinks, calls the tool with `San Francisco` as the city, and stops so your code can run it.

```json Response
{
  "id": "msg_014p7gG3wDgGV9EUtLvnow3U",
  "role": "assistant",
  "content": [
    { "type": "thinking", "thinking": "", "signature": "EosnCkYICxIMMb3L" },
    {
      "type": "tool_use",
      "id": "toolu_01T1x1fJ34qAmk2tNTrN7Up6",
      "name": "get_weather",
      "input": { "city": "San Francisco" }
    }
  ],
  "model": "claude-opus-5-6",
  "stop_reason": "tool_use",
  "usage": { "input_tokens": 610, "output_tokens": 74 }
}
```
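
One way to find the call in this response is to filter `content` by block type. This sketch uses only the fields it reads from the response above, and `tool_calls` is a hypothetical helper.

```python
# The fields of the first response that this step reads.
first_response = {
    "stop_reason": "tool_use",
    "content": [
        {"type": "thinking", "thinking": "", "signature": "EosnCkYICxIMMb3L"},
        {
            "type": "tool_use",
            "id": "toolu_01T1x1fJ34qAmk2tNTrN7Up6",
            "name": "get_weather",
            "input": {"city": "San Francisco"},
        },
    ],
}


def tool_calls(response):
    """Hypothetical helper: return the tool_use blocks Claude is waiting on."""
    if response["stop_reason"] != "tool_use":
        return []
    return [block for block in response["content"] if block["type"] == "tool_use"]


for call in tool_calls(first_response):
    print(call["name"], call["input"])
# get_weather {'city': 'San Francisco'}
```

Filtering by `type` matters because the call isn’t the first block: here `content[0]` is the thinking block.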

## The second request and the answer

The second request repeats everything in the first, then appends two messages: the response’s `content` as an `assistant` message, and the tool’s result as a `user` message.

```json Request
{
  "model": "claude-opus-5-6",
  "max_tokens": 4096,
  "tools": [
    {
      "name": "get_weather",
      "description": "Get the weather forecast for a city.",
      "input_schema": {
        "type": "object",
        "properties": { "city": { "type": "string" } },
        "required": ["city"]
      }
    }
  ],
  "messages": [
    { "role": "user", "content": "What should I pack for Lands End today?" },
    {
      "role": "assistant",
      "content": [
        { "type": "thinking", "thinking": "", "signature": "EosnCkYICxIMMb3L" },
        {
          "type": "tool_use",
          "id": "toolu_01T1x1fJ34qAmk2tNTrN7Up6",
          "name": "get_weather",
          "input": { "city": "San Francisco" }
        }
      ]
    },
    {
      "role": "user",
      "content": [
        {
          "type": "tool_result",
          "tool_use_id": "toolu_01T1x1fJ34qAmk2tNTrN7Up6",
          "content": "Morning fog, then sun. High of 64°F, wind 15 mph."
        }
      ]
    }
  ]
}
```
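
A minimal sketch of building this body from the first request and response. `next_request` and `run_tool` are hypothetical helpers, and `run_tool` returns the forecast string from the request above instead of calling a weather service. The `tools` array is left out for brevity; a real request includes it.

```python
# "tools" is omitted for brevity; next_request copies it when present.
first_request = {
    "model": "claude-opus-5-6",
    "max_tokens": 4096,
    "messages": [{"role": "user", "content": "What should I pack for Lands End today?"}],
}
first_content = [
    {"type": "thinking", "thinking": "", "signature": "EosnCkYICxIMMb3L"},
    {
        "type": "tool_use",
        "id": "toolu_01T1x1fJ34qAmk2tNTrN7Up6",
        "name": "get_weather",
        "input": {"city": "San Francisco"},
    },
]


def run_tool(name, tool_input):
    """Hypothetical stub: a real version would look up the forecast."""
    return "Morning fog, then sun. High of 64°F, wind 15 mph."


def next_request(request, content):
    """Hypothetical helper: extend a request with Claude's turn and the results."""
    results = [
        {
            "type": "tool_result",
            "tool_use_id": block["id"],  # Repeats the ID of the call.
            "content": run_tool(block["name"], block["input"]),
        }
        for block in content
        if block["type"] == "tool_use"
    ]
    return {
        **request,  # Keeps model, max_tokens, and any other fields.
        "messages": [
            *request["messages"],
            {"role": "assistant", "content": content},  # Unchanged, thinking included.
            {"role": "user", "content": results},
        ],
    }


second_request = next_request(first_request, first_content)
print([message["role"] for message in second_request["messages"]])
# ['user', 'assistant', 'user']
```

Passing `content` through whole, rather than rebuilding it block by block, keeps the thinking block and its `signature` intact.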

Claude reads the result, answers, and ends its turn.

```json Response
{
  "id": "msg_018gCsTGsXkYJVqYPxTgDHBU",
  "role": "assistant",
  "content": [{ "type": "text", "text": "Bring a windbreaker, sunglasses, and water." }],
  "model": "claude-opus-5-6",
  "stop_reason": "end_turn",
  "usage": { "input_tokens": 720, "output_tokens": 41 }
}
```
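
This sketch reads the answer from the final response and adds up the `usage` figures of both responses, assuming you kept each one. `answer_text` is a hypothetical helper, and the token counts are the ones shown above.

```python
# The fields of each response that this step reads.
first_response = {"usage": {"input_tokens": 610, "output_tokens": 74}}
second_response = {
    "content": [{"type": "text", "text": "Bring a windbreaker, sunglasses, and water."}],
    "usage": {"input_tokens": 720, "output_tokens": 41},
}


def answer_text(response):
    """Hypothetical helper: join the text blocks of a response."""
    return "".join(block["text"] for block in response["content"] if block["type"] == "text")


# Each response reports usage for its own request, so sum across the loop.
responses = [first_response, second_response]
total_input = sum(response["usage"]["input_tokens"] for response in responses)
total_output = sum(response["usage"]["output_tokens"] for response in responses)

print(answer_text(second_response))  # Bring a windbreaker, sunglasses, and water.
print(total_input, total_output)  # 1330 115
```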

## What you’ll notice

* **The stop reason drives the loop:** `tool_use` calls for another request, and `end_turn` ends the loop. [Stop reasons](https://platform.claude.com/docs/en/build-with-claude/handling-stop-reasons) lists the rest.
* **The thinking block goes back:** Its text is empty, but the block is still required during tool use. [Thinking with tool use](https://platform.claude.com/docs/en/build-with-claude/thinking/reference/tool-use) has the rules.
* **The IDs match:** `tool_use_id` repeats the `id` of the `tool_use` block, and the result goes in a `user` message. [Handle tool calls](https://platform.claude.com/docs/en/agents-and-tools/tool-use/handle-tool-calls) has the fields.
* **Input grows:** The second request is billed for the tool definition, the question, the call, and the result, so `input_tokens` rises from 610 to 720.
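
The points above can be sketched as one loop. `run_loop`, `fake_send`, and the `max_requests` cap are hypothetical, and `fake_send` replays this page’s two responses instead of calling the API. Treating every other stop reason as an error is a simplification.

```python
def run_loop(request, send, handlers, max_requests=10):
    """Hypothetical loop: resend until Claude ends its turn."""
    messages = list(request["messages"])
    for _ in range(max_requests):  # Assumed cap, guards against endless loops.
        response = send({**request, "messages": messages})
        content = response["content"]
        if response["stop_reason"] == "end_turn":
            return "".join(b["text"] for b in content if b["type"] == "text")
        if response["stop_reason"] != "tool_use":
            # Simplification: real code handles the other stop reasons.
            raise RuntimeError(f"Unhandled stop reason: {response['stop_reason']}")
        results = [
            {
                "type": "tool_result",
                "tool_use_id": b["id"],
                "content": handlers[b["name"]](**b["input"]),
            }
            for b in content
            if b["type"] == "tool_use"
        ]
        # The assistant content goes back whole, so the history only grows.
        messages = messages + [
            {"role": "assistant", "content": content},
            {"role": "user", "content": results},
        ]
    raise RuntimeError("Too many requests")


# The two responses from this page, trimmed to the fields the loop reads.
scripted = iter([
    {
        "stop_reason": "tool_use",
        "content": [
            {"type": "thinking", "thinking": "", "signature": "EosnCkYICxIMMb3L"},
            {
                "type": "tool_use",
                "id": "toolu_01T1x1fJ34qAmk2tNTrN7Up6",
                "name": "get_weather",
                "input": {"city": "San Francisco"},
            },
        ],
    },
    {
        "stop_reason": "end_turn",
        "content": [{"type": "text", "text": "Bring a windbreaker, sunglasses, and water."}],
    },
])
sent = []


def fake_send(body):
    """Hypothetical stand-in for the HTTP call: record the body, replay a response."""
    sent.append(body)
    return next(scripted)


# "tools" is omitted because fake_send ignores it; a real request includes it.
request = {
    "model": "claude-opus-5-6",
    "max_tokens": 4096,
    "messages": [{"role": "user", "content": "What should I pack for Lands End today?"}],
}
# Hypothetical stub that returns the forecast string from this page.
handlers = {"get_weather": lambda city: "Morning fog, then sun. High of 64°F, wind 15 mph."}

answer = run_loop(request, fake_send, handlers)
print(answer)  # Bring a windbreaker, sunglasses, and water.
print([len(body["messages"]) for body in sent])  # [1, 3]
```

Passing `send` as an argument lets you compare the recorded bodies in `sent` with the requests on this page before you switch to a real HTTP call.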