---
title: Reminding a quiet agent to send progress updates
url: https://platform.claude.com/docs/en/build-with-claude/thinking/examples/reminding-a-quiet-agent-to-send-progress-updates
description: Count silent tool-calling steps, and send a turn-scoped system message that asks Claude for an update.
featureMetadata:
  status: beta
  betaHeader: thinking-display-updates-2026-08-18
  zdr:
    eligibility: eligible
    note: Restrictions apply to [Covered Models](https://platform.claude.com/docs/en/manage-claude/api-and-data-retention#model-specific-data-retention-requirements).
  supportedModels:
    - claude-fable-5-2
    - claude-mythos-5-2
    - claude-fable-5-1
    - claude-mythos-5-1
    - claude-fable-5
    - claude-opus-5-6
    - claude-opus-5-5
    - claude-sonnet-5-6
    - claude-sonnet-5-5
  supportedPlatforms:
    Claude API: beta
    Amazon Bedrock: beta
    Amazon Bedrock (bedrock-runtime):
      availability: beta
      note: Send the beta in the `anthropic_beta` array of the request body.
    Claude Platform on AWS: beta
    Claude Models on Google Cloud (Anthropic managed): beta
    Claude Models on Google Cloud (Google managed): beta
    Microsoft Foundry: beta
---

During a long run of tool calls, an agent can go quiet while a person waits. [Turn-scoped system messages](https://platform.claude.com/docs/en/build-with-claude/mid-conversation-system-messages#turn-scoped-system-messages) give Claude an instruction that lasts until the next user message, so you can use one to ask for a progress update. Send the reminder only after several silent steps, so that it arrives only when it’s needed.
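
As a minimal sketch, here is where the reminder sits in the conversation. It uses plain dictionaries and makes no API call. The `system` role and the `clear_at` field come from the examples on this page, and the tool call ID `toolu_example` is a made-up placeholder.

```python
messages = [
    {"role": "user", "content": "Find out why app.py fails at startup."},
    {
        "role": "assistant",
        # A silent step: a tool call with no text for the user
        "content": [
            {
                "type": "tool_use",
                "id": "toolu_example",  # Hypothetical ID
                "name": "read_file",
                "input": {"path": "app.py"},
            }
        ],
    },
    {
        "role": "user",
        "content": [
            {
                "type": "tool_result",
                "tool_use_id": "toolu_example",
                "content": "from db import connect\nconnect()\n",
            }
        ],
    },
    # The turn-scoped reminder follows the tool results
    {
        "role": "system",
        "content": (
            "The user hasn't heard from you in a while: "
            "say in a few words what you're doing, then continue."
        ),
        "clear_at": "next_user_message",
    },
]

print([message["role"] for message in messages])
# ['user', 'assistant', 'user', 'system']
```

This sketch shows only one silent step to stay short. In practice, several silent steps come before the reminder.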

## Count silent steps and send the reminder

The loop requests [progress updates](https://platform.claude.com/docs/en/build-with-claude/thinking/progress-updates) by setting `display` to `"updates"`, counts consecutive steps that show the user nothing, and appends the reminder after the tool results once the count reaches a limit.
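
A step counts as silent when none of its blocks has text to show. The following sketch isolates that check, assuming content blocks are plain dictionaries rather than SDK objects. The helper name `shows_user_something`, the tool call ID, and the sample update text are hypothetical.

```python
def shows_user_something(content: list[dict]) -> bool:
    """Hypothetical helper: True if any block has text the user can see."""
    for block in content:
        if block["type"] == "text" and block.get("text"):
            return True
        # With display set to "updates", non-empty thinking is a progress update
        if block["type"] == "thinking" and block.get("thinking"):
            return True
    return False


tool_call = {
    "type": "tool_use",
    "id": "toolu_example",  # Hypothetical ID
    "name": "read_file",
    "input": {"path": "db.py"},
}
with_update = [{"type": "thinking", "thinking": "Checking db.py next."}, tool_call]
empty_thinking = [{"type": "thinking", "thinking": ""}, tool_call]

print(shows_user_something(with_update))  # True
print(shows_user_something(empty_thinking))  # False
print(shows_user_something([tool_call]))  # False
```

The check looks at the text inside each block, not at whether a `thinking` block exists, because an empty block shows the user nothing.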

<CodeGroup exclude="shell">
  ```python Python
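  import anthropic
  from anthropic.types.beta import (
      BetaMessageParam,
      BetaToolParam,
      BetaToolResultBlockParam,
  )

  client = anthropic.Anthropic()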

  REMINDER = (
      "The user hasn't heard from you in a while: "
      "say in a few words what you're doing, then continue."
  )
  QUIET_LIMIT = 5
  MAX_REMINDERS = 3
  FILES = {
      "app.py": "from db import connect\nconnect()\n",
      "db.py": "def connect():\n    raise TimeoutError\n",
  }

  tools: list[BetaToolParam] = [
      {
          "name": "read_file",
          "description": "Read a text file from the project.",
          "input_schema": {
              "type": "object",
              "properties": {"path": {"type": "string"}},
              "required": ["path"],
          },
      }
  ]
  messages: list[BetaMessageParam] = [
      {"role": "user", "content": "Find out why app.py fails at startup."}
  ]
  quiet_steps = 0
  reminders = 0

  while True:
      response = client.beta.messages.create(
          model="claude-opus-5-6",
          max_tokens=16000,
          betas=[
              "thinking-display-updates-2026-08-18",
              "mid-conversation-system-clear-at-2026-08-21",
          ],
          tools=tools,
          messages=messages,
          # Progress updates come back with text
          thinking={"type": "adaptive", "display": "updates"},
      )
      messages.append({"role": "assistant", "content": response.content})

      spoke = False
      results: list[BetaToolResultBlockParam] = []
      for block in response.content:
          match block.type:
              case "text" if block.text:
                  print(block.text)
                  spoke = True
              case "thinking" if block.thinking:
                  print(f"[update] {block.thinking}")
                  spoke = True
              case "tool_use":
                  path = str(block.input.get("path"))
                  results.append(
                      {
                          "type": "tool_result",
                          "tool_use_id": block.id,
                          "content": FILES.get(path, f"File not found: {path}"),
                          "is_error": path not in FILES,
                      }
                  )
      if response.stop_reason != "tool_use":
          break
      messages.append({"role": "user", "content": results})

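      # Visible text resets both counters. After QUIET_LIMIT silent steps,
      # append a reminder, at most MAX_REMINDERS times in a row.
      if spoke: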
          quiet_steps = reminders = 0
      else:
          quiet_steps += 1
      if quiet_steps >= QUIET_LIMIT and reminders < MAX_REMINDERS:
          messages.append(
              {
                  "role": "system",
                  "content": REMINDER,
                  "clear_at": "next_user_message",
              }
          )
          quiet_steps = 0
          reminders += 1
  ```

  ```typescript TypeScript
  import Anthropic from "@anthropic-ai/sdk";

  const client = new Anthropic();

  const REMINDER =
    "The user hasn't heard from you in a while: " +
    "say in a few words what you're doing, then continue.";
  const QUIET_LIMIT = 5;
  const MAX_REMINDERS = 3;
  const FILES = new Map([
    ["app.py", "from db import connect\nconnect()\n"],
    ["db.py", "def connect():\n    raise TimeoutError\n"]
  ]);

  const tools: Anthropic.Beta.Messages.BetaTool[] = [
    {
      name: "read_file",
      description: "Read a text file from the project.",
      input_schema: {
        type: "object",
        properties: { path: { type: "string" } },
        required: ["path"]
      }
    }
  ];
  const messages: Anthropic.Beta.Messages.BetaMessageParam[] = [
    { role: "user", content: "Find out why app.py fails at startup." }
  ];
  let quietSteps = 0;
  let reminders = 0;

  while (true) {
    const response = await client.beta.messages.create({
      model: "claude-opus-5-6",
      max_tokens: 16000,
      betas: [
        "thinking-display-updates-2026-08-18",
        "mid-conversation-system-clear-at-2026-08-21"
      ],
      tools,
      messages,
      // Progress updates come back with text
      thinking: { type: "adaptive", display: "updates" }
    });
    messages.push({ role: "assistant", content: response.content });

    let spoke = false;
    const results: Anthropic.Beta.Messages.BetaToolResultBlockParam[] = [];
    for (const block of response.content) {
      switch (block.type) {
        case "text":
          if (block.text) {
            console.log(block.text);
            spoke = true;
          }
          break;
        case "thinking":
          if (block.thinking) {
            console.log(`[update] ${block.thinking}`);
            spoke = true;
          }
          break;
        case "tool_use": {
          const { path } = block.input as { path: string };
          const text = FILES.get(path);
          results.push({
            type: "tool_result",
            tool_use_id: block.id,
            content: text ?? `File not found: ${path}`,
            is_error: text === undefined
          });
          break;
        }
      }
    }
    if (response.stop_reason !== "tool_use") {
      break;
    }
    messages.push({ role: "user", content: results });

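    // Visible text resets both counters. After QUIET_LIMIT silent steps,
    // append a reminder, at most MAX_REMINDERS times in a row.
    if (spoke) {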
      quietSteps = 0;
      reminders = 0;
    } else {
      quietSteps += 1;
    }

    if (quietSteps >= QUIET_LIMIT && reminders < MAX_REMINDERS) {
      messages.push({
        role: "system",
        content: REMINDER,
        clear_at: "next_user_message"
      });
      quietSteps = 0;
      reminders += 1;
    }
  }
  ```

  ```csharp C#
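  // Assumes implicit usings and the SDK's Anthropic.Models.* namespace layout
  using System.Text.Json;
  using Anthropic;
  using Anthropic.Models.Beta.Messages;
  using Model = Anthropic.Models.Messages.Model;

  AnthropicClient client = new();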

  const string Reminder =
      "The user hasn't heard from you in a while: "
      + "say in a few words what you're doing, then continue.";
  const int QuietLimit = 5;
  const int MaxReminders = 3;
  Dictionary<string, string> files = new()
  {
      ["app.py"] = "from db import connect\nconnect()\n",
      ["db.py"] = "def connect():\n    raise TimeoutError\n",
  };

  List<BetaToolUnion> tools =
  [
      new BetaTool
      {
          Name = "read_file",
          Description = "Read a text file from the project.",
          InputSchema = new InputSchema
          {
              Properties = new Dictionary<string, JsonElement>
              {
                  ["path"] = JsonSerializer.SerializeToElement(
                      new { type = "string" }
                  ),
              },
              Required = ["path"],
          },
      },
  ];
  List<BetaMessageParam> messages =
  [
      new BetaUserMessageParam
      {
          Content = "Find out why app.py fails at startup.",
      },
  ];
  var quietSteps = 0;
  var reminders = 0;

  while (true)
  {
      var response = await client.Beta.Messages.Create(new()
      {
          Model = Model.ClaudeOpus5_6,
          MaxTokens = 16000,
          Betas =
          [
              "thinking-display-updates-2026-08-18",
              "mid-conversation-system-clear-at-2026-08-21",
          ],
          Tools = tools,
          Messages = messages,
          // Progress updates come back with text
          Thinking = new BetaThinkingConfigAdaptive
          {
              Display = Display.Updates,
          },
      });
      messages.Add(new BetaAssistantMessageParam
      {
          Content = response.Content
              .Select(block => new BetaContentBlockParam(block.Json))
              .ToList(),
      });

      var spoke = false;
      List<BetaContentBlockParam> results = [];
      foreach (var block in response.Content)
      {
          if (block.TryPickText(out var text) && text.Text != "")
          {
              Console.WriteLine(text.Text);
              spoke = true;
          }
          else if (block.TryPickThinking(out var thinking)
              && thinking.Thinking != "")
          {
              Console.WriteLine($"[update] {thinking.Thinking}");
              spoke = true;
          }
          else if (block.TryPickToolUse(out var toolUse))
          {
              var path = toolUse.Input["path"].GetString() ?? "";
              var found = files.TryGetValue(path, out var content);
              results.Add(new BetaToolResultBlockParam
              {
                  ToolUseID = toolUse.ID,
                  Content = content ?? $"File not found: {path}",
                  IsError = !found,
              });
          }
      }
      if (response.StopReason != BetaStopReason.ToolUse)
      {
          break;
      }
      messages.Add(new BetaUserMessageParam { Content = results });

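      // Visible text resets both counters. After QuietLimit silent steps,
      // append a reminder, at most MaxReminders times in a row.
      if (spoke)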
      {
          quietSteps = reminders = 0;
      }
      else
      {
          quietSteps++;
      }
      if (quietSteps >= QuietLimit && reminders < MaxReminders)
      {
          messages.Add(new BetaSystemMessageParam
          {
              Content = Reminder,
              ClearAt = ClearAt.NextUserMessage,
          });
          quietSteps = 0;
          reminders++;
      }
  }
  ```

  ```go Go
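  package main

  import (
  	"context"
  	"encoding/json"
  	"fmt"
  	"log"

  	"github.com/anthropics/anthropic-sdk-go/v2"
  )

  const (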
  	reminder = "The user hasn't heard from you in a while: " +
  		"say in a few words what you're doing, then continue."
  	quietLimit   = 5
  	maxReminders = 3
  )

  var files = map[string]string{
  	"app.py": "from db import connect\nconnect()\n",
  	"db.py":  "def connect():\n    raise TimeoutError\n",
  }

  func main() {
  	client := anthropic.NewClient()

  	tools := []anthropic.BetaToolUnionParam{
  		{OfTool: &anthropic.BetaToolParam{
  			Name: "read_file",
  			Description: anthropic.String(
  				"Read a text file from the project.",
  			),
  			InputSchema: anthropic.BetaToolInputSchemaParam{
  				Properties: map[string]any{
  					"path": map[string]any{"type": "string"},
  				},
  				Required: []string{"path"},
  			},
  		}},
  	}
  	messages := []anthropic.BetaMessageParam{
  		anthropic.NewBetaUserMessage(
  			anthropic.NewBetaTextBlock(
  				"Find out why app.py fails at startup.",
  			),
  		),
  	}
  	quietSteps, reminders := 0, 0
  	// Progress updates come back with text
  	thinking := anthropic.BetaThinkingConfigParamUnion{
  		OfAdaptive: &anthropic.BetaThinkingConfigAdaptiveParam{
  			Display: anthropic.BetaThinkingConfigAdaptiveDisplayUpdates,
  		},
  	}
  	reminderMessage := anthropic.BetaSystemMessageParam{
  		Content: []anthropic.BetaSystemMessageParamContentUnion{
  			{OfText: &anthropic.BetaTextBlockParam{Text: reminder}},
  		},
  		ClearAt: anthropic.BetaSystemMessageParamClearAtNextUserMessage,
  	}

  	ctx := context.Background()
  	for {
  		params := anthropic.BetaMessageNewParams{
  			Model:     anthropic.ModelClaudeOpus5_6,
  			MaxTokens: 16000,
  			Betas: []anthropic.AnthropicBeta{
  				"thinking-display-updates-2026-08-18",
  				"mid-conversation-system-clear-at-2026-08-21",
  			},
  			Tools:    tools,
  			Messages: messages,
  			Thinking: thinking,
  		}
  		response, err := client.Beta.Messages.New(ctx, params)
  		if err != nil {
  			log.Fatal(err)
  		}
  		messages = append(messages, response.ToParam())

  		spoke := false
  		var results []anthropic.BetaContentBlockParamUnion
  		for _, block := range response.Content {
  			switch b := block.AsAny().(type) {
  			case anthropic.BetaTextBlock:
  				if b.Text != "" {
  					fmt.Println(b.Text)
  					spoke = true
  				}
  			case anthropic.BetaThinkingBlock:
  				if b.Thinking != "" {
  					fmt.Println("[update]", b.Thinking)
  					spoke = true
  				}
  			case anthropic.BetaToolUseBlock:
  				var input struct {
  					Path string `json:"path"`
  				}
  				raw := []byte(b.JSON.Input.Raw())
  				if err := json.Unmarshal(raw, &input); err != nil {
  					log.Fatal(err)
  				}
  				text, found := files[input.Path]
  				if !found {
  					text = "File not found: " + input.Path
  				}
  				results = append(
  					results,
  					anthropic.NewBetaToolResultBlock(b.ID, text, !found),
  				)
  			}
  		}
  		if response.StopReason != anthropic.BetaStopReasonToolUse {
  			break
  		}
  		messages = append(
  			messages,
  			anthropic.NewBetaUserMessage(results...),
  		)

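  		// Visible text resets both counters. After quietLimit silent steps,
  		// append a reminder, at most maxReminders times in a row.
  		if spoke {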
  			quietSteps, reminders = 0, 0
  		} else {
  			quietSteps++
  		}
  		if quietSteps >= quietLimit && reminders < maxReminders {
  			messages = append(messages, anthropic.BetaMessageParam{
  				OfSystem: &reminderMessage,
  			})
  			quietSteps = 0
  			reminders++
  		}
  	}
  }
  ```

  ```java Java
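  import com.anthropic.client.AnthropicClient;
  import com.anthropic.client.okhttp.AnthropicOkHttpClient;
  import com.anthropic.core.JsonValue;
  import com.anthropic.models.beta.messages.*;
  import com.anthropic.models.messages.Model;
  import java.util.ArrayList;
  import java.util.List;
  import java.util.Map;

  static final String REMINDER =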
      "The user hasn't heard from you in a while: "
          + "say in a few words what you're doing, then continue.";
  static final int QUIET_LIMIT = 5;
  static final int MAX_REMINDERS = 3;
  static final Map<String, String> FILES = Map.of(
      "app.py", "from db import connect\nconnect()\n",
      "db.py", "def connect():\n    raise TimeoutError\n");

  record ReadFile(String path) {}

  void main() {
      AnthropicClient client = AnthropicOkHttpClient.fromEnv();

      BetaTool readFile = BetaTool.builder()
          .name("read_file")
          .description("Read a text file from the project.")
          .inputSchema(BetaTool.InputSchema.builder()
              .properties(
                  JsonValue.from(Map.of("path", Map.of("type", "string"))))
              .required(List.of("path"))
              .build())
          .build();
      List<BetaMessageParam> messages = new ArrayList<>();
      messages.add(
          BetaMessageParam.ofUser("Find out why app.py fails at startup."));
      int quietSteps = 0;
      int reminders = 0;

      while (true) {
          var params = MessageCreateParams.builder()
              .model(Model.CLAUDE_OPUS_5_6)
              .maxTokens(16000)
              .addBeta("thinking-display-updates-2026-08-18")
              .addBeta("mid-conversation-system-clear-at-2026-08-21")
              .addTool(readFile)
              .messages(messages)
              // Progress updates come back with text
              .thinking(BetaThinkingConfigAdaptive.builder()
                  .display(BetaThinkingConfigAdaptive.Display.UPDATES)
                  .build())
              .build();
          BetaMessage response = client.beta().messages().create(params);
          messages.add(response.toParam());

          boolean spoke = false;
          List<BetaContentBlockParam> results = new ArrayList<>();
          for (BetaContentBlock block : response.content()) {
              switch (block.type().value()) {
                  case TEXT -> {
                      String text = block.asText().text();
                      if (!text.isEmpty()) {
                          IO.println(text);
                          spoke = true;
                      }
                  }
                  case THINKING -> {
                      String update = block.asThinking().thinking();
                      if (!update.isEmpty()) {
                          IO.println("[update] " + update);
                          spoke = true;
                      }
                  }
                  case TOOL_USE -> {
                      BetaToolUseBlock toolUse = block.asToolUse();
                      String path =
                          toolUse._input().convert(ReadFile.class).path();
                      String text =
                          FILES.getOrDefault(path, "File not found: " + path);
                      results.add(BetaContentBlockParam.ofToolResult(
                          BetaToolResultBlockParam.builder()
                              .toolUseId(toolUse.id())
                              .content(text)
                              .isError(!FILES.containsKey(path))
                              .build()));
                  }
              }
          }
          if (!response.stopReason()
                  .map(BetaStopReason.TOOL_USE::equals)
                  .orElse(false)) {
              break;
          }
          messages.add(
              BetaMessageParam.ofUserOfContentBlockParams(results));

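          // Visible text resets both counters. After QUIET_LIMIT silent steps,
          // append a reminder, at most MAX_REMINDERS times in a row.
          if (spoke) {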
              quietSteps = 0;
              reminders = 0;
          } else {
              quietSteps++;
          }
          if (quietSteps >= QUIET_LIMIT && reminders < MAX_REMINDERS) {
              var reminder = BetaSystemMessageParam.builder()
                  .content(REMINDER)
                  .clearAt(BetaSystemMessageParam.ClearAt.NEXT_USER_MESSAGE)
                  .build();
              messages.add(BetaMessageParam.ofSystem(reminder));
              quietSteps = 0;
              reminders++;
          }
      }
  }
  ```

  ```php PHP
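  <?php

  require_once __DIR__ . '/vendor/autoload.php';

  use Anthropic\Beta\Messages\BetaAssistantMessageParam;
  use Anthropic\Beta\Messages\BetaStopReason;
  use Anthropic\Beta\Messages\BetaSystemMessageParam;
  use Anthropic\Beta\Messages\BetaToolResultBlockParam;
  use Anthropic\Beta\Messages\BetaUserMessageParam;
  use Anthropic\Client;
  use Anthropic\Messages\Model;

  $client = new Client();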

  const REMINDER = "The user hasn't heard from you in a while: "
      . "say in a few words what you're doing, then continue.";
  const QUIET_LIMIT = 5;
  const MAX_REMINDERS = 3;
  const FILES = [
      'app.py' => "from db import connect\nconnect()\n",
      'db.py' => "def connect():\n    raise TimeoutError\n",
  ];

  $tools = [
      [
          'name' => 'read_file',
          'description' => 'Read a text file from the project.',
          'inputSchema' => [
              'type' => 'object',
              'properties' => ['path' => ['type' => 'string']],
              'required' => ['path'],
          ],
      ],
  ];
  $messages = [
      BetaUserMessageParam::with(content: 'Find out why app.py fails at startup.'),
  ];
  $quietSteps = 0;
  $reminders = 0;

  while (true) {
      $response = $client->beta->messages->create(
          model: Model::CLAUDE_OPUS_5_6,
          maxTokens: 16000,
          betas: [
              'thinking-display-updates-2026-08-18',
              'mid-conversation-system-clear-at-2026-08-21',
          ],
          tools: $tools,
          messages: $messages,
          // Progress updates come back with text
          thinking: ['type' => 'adaptive', 'display' => 'updates'],
      );
      $messages[] = BetaAssistantMessageParam::fromArray([
          'content' => $response->content,
      ]);

      $spoke = false;
      $results = [];
      foreach ($response->content as $block) {
          switch (true) {
              case $block instanceof \Anthropic\Beta\Messages\BetaTextBlock:
                  if ($block->text !== '') {
                      echo $block->text, PHP_EOL;
                      $spoke = true;
                  }
                  break;
              case $block instanceof \Anthropic\Beta\Messages\BetaThinkingBlock:
                  if ($block->thinking !== '') {
                      echo "[update] {$block->thinking}", PHP_EOL;
                      $spoke = true;
                  }
                  break;
              case $block instanceof \Anthropic\Beta\Messages\BetaToolUseBlock:
                  /** @var array{path: string} $input */
                  $input = $block->input;
                  $path = $input['path'];
                  $results[] = BetaToolResultBlockParam::with(
                      toolUseID: $block->id,
                      content: FILES[$path] ?? "File not found: {$path}",
                      isError: !isset(FILES[$path]),
                  );
                  break;
          }
      }
      if ($response->stopReason !== BetaStopReason::TOOL_USE->value) {
          break;
      }
      $messages[] = BetaUserMessageParam::with(content: $results);

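      // Visible text resets both counters. After QUIET_LIMIT silent steps,
      // append a reminder, at most MAX_REMINDERS times in a row.
      if ($spoke) {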
          $quietSteps = $reminders = 0;
      } else {
          $quietSteps++;
      }
      if ($quietSteps >= QUIET_LIMIT && $reminders < MAX_REMINDERS) {
          $messages[] = BetaSystemMessageParam::with(
              content: REMINDER,
              clearAt: 'next_user_message',
          );
          $quietSteps = 0;
          $reminders++;
      }
  }
  ```

  ```ruby Ruby
  require "anthropic"

  client = Anthropic::Client.new

  REMINDER =
    "The user hasn't heard from you in a while: " \
    "say in a few words what you're doing, then continue."
  QUIET_LIMIT = 5
  MAX_REMINDERS = 3
  FILES = {
    "app.py" => "from db import connect\nconnect()\n",
    "db.py" => "def connect():\n    raise TimeoutError\n"
  }

  tools = [
    {
      name: "read_file",
      description: "Read a text file from the project.",
      input_schema: {
        type: "object",
        properties: {path: {type: "string"}},
        required: ["path"]
      }
    }
  ]
  messages = [
    {role: "user", content: "Find out why app.py fails at startup."}
  ]
  quiet_steps = 0
  reminders = 0

  loop do
    response = client.beta.messages.create(
      model: Anthropic::Model::CLAUDE_OPUS_5_6,
      max_tokens: 16000,
      betas: [
        "thinking-display-updates-2026-08-18",
        "mid-conversation-system-clear-at-2026-08-21"
      ],
      tools: tools,
      messages: messages,
      # Progress updates come back with text
      thinking: {type: "adaptive", display: "updates"}
    )
    messages << {role: "assistant", content: response.content}

    spoke = false
    results = []
    response.content.each do |block|
      case block
      when Anthropic::Models::Beta::BetaTextBlock
        next if block.text.empty?
        puts block.text
        spoke = true
      when Anthropic::Models::Beta::BetaThinkingBlock
        next if block.thinking.empty?
        puts "[update] #{block.thinking}"
        spoke = true
      when Anthropic::Models::Beta::BetaToolUseBlock
        path = block.input[:path]
        results << {
          type: "tool_result",
          tool_use_id: block.id,
          content: FILES.fetch(path, "File not found: #{path}"),
          is_error: !FILES.key?(path)
        }
      end
    end
    break unless response.stop_reason == :tool_use

    messages << {role: "user", content: results}

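    # Visible text resets both counters. After QUIET_LIMIT silent steps,
    # append a reminder, at most MAX_REMINDERS times in a row.
    if spoke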
      quiet_steps = reminders = 0
    else
      quiet_steps += 1
    end
    if quiet_steps >= QUIET_LIMIT && reminders < MAX_REMINDERS
      messages << {
        role: "system",
        content: REMINDER,
        clear_at: "next_user_message"
      }
      quiet_steps = 0
      reminders += 1
    end
  end
  ```

  ```rust Rust
  // cargo add anthropic schemars serde \
  //   --features anthropic/schemars,serde/derive
  // ...
  const REMINDER: &str = "The user hasn't heard from you in a while: \
      say in a few words what you're doing, then continue.";
  const QUIET_LIMIT: u32 = 5;
  const MAX_REMINDERS: u32 = 3;

  #[derive(Deserialize, JsonSchema)]
  struct ReadFile {
      path: String,
  }

  fn read_file(call: &BetaToolUseBlock) -> BetaToolResultBlockParam {
      match call.parse_input::<ReadFile>() {
          Ok(input) => match input.path.as_str() {
              "app.py" => call.result("from db import connect\nconnect()\n"),
              "db.py" => call.result("def connect():\n    raise TimeoutError\n"),
              path => call.error_result(format!("File not found: {path}")),
          },
          Err(error) => call.error_result(error.to_string()),
      }
  }

  #[tokio::main]
  async fn main() -> anthropic::Result<()> {
      let client = Client::from_env()?;

      let tool = BetaTool::for_type::<ReadFile>("read_file")
          .description("Read a text file from the project.");
      let question = BetaMessageParam::user("Find out why app.py fails at startup.");
      let mut params = MessageCreateParams::builder()
          .model(Model::ClaudeOpus5_6)
          .max_tokens(16_000)
          .messages([question])
          .add_beta(AnthropicBeta::ThinkingDisplayUpdates2026_08_18)
          .add_beta(AnthropicBeta::MidConversationSystemClearAt2026_08_21)
          .add_tool(tool)
          // Progress updates come back with text
          .thinking(BetaThinkingConfigAdaptive::new().display(BetaThinkingDisplayMode::Updates))
          .build();
      let (mut quiet_steps, mut reminders) = (0, 0);

      loop {
          let response = client.beta().messages().create(&params).await?;

          let mut spoke = false;
          for block in &response.content {
              match block {
                  BetaContentBlock::Text(block) if !block.text.is_empty() => {
                      println!("{}", block.text);
                      spoke = true;
                  }
                  BetaContentBlock::Thinking(block) if !block.thinking.is_empty() => {
                      println!("[update] {}", block.thinking);
                      spoke = true;
                  }
                  _ => {}
              }
          }
          if response.stop_reason != Some(BetaStopReason::ToolUse) {
              break;
          }
          let tool_results: Vec<_> = response.tool_uses().map(read_file).collect();
          params = params
              .add_message(response)
              .add_message(BetaMessageParam::user(tool_results));

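          // Visible text resets both counters. After QUIET_LIMIT silent steps,
          // append a reminder, at most MAX_REMINDERS times in a row.
          if spoke {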
              (quiet_steps, reminders) = (0, 0);
          } else {
              quiet_steps += 1;
          }
          if quiet_steps >= QUIET_LIMIT && reminders < MAX_REMINDERS {
              params = params.add_message(
                  BetaSystemMessageParam::new(REMINDER)
                      .clear_at(BetaSystemMessageParamClearAt::NextUserMessage),
              );
              quiet_steps = 0;
              reminders += 1;
          }
      }
      Ok(())
  }
  ```
</CodeGroup>
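
To see when reminders go out, you can run the counting logic from the loop on its own. This sketch replaces API responses with a list of booleans, one per tool-calling step, that say whether the step showed the user anything. The function name `reminder_steps` is hypothetical.

```python
QUIET_LIMIT = 5
MAX_REMINDERS = 3


def reminder_steps(spoke_by_step: list[bool]) -> list[int]:
    """Hypothetical helper: list the 1-based steps followed by a reminder."""
    quiet_steps = reminders = 0
    sent = []
    for step, spoke in enumerate(spoke_by_step, start=1):
        if spoke:
            quiet_steps = reminders = 0
        else:
            quiet_steps += 1
        if quiet_steps >= QUIET_LIMIT and reminders < MAX_REMINDERS:
            sent.append(step)
            quiet_steps = 0
            reminders += 1
    return sent


# Silent throughout: the cap stops reminders after the third one
print(reminder_steps([False] * 25))  # [5, 10, 15]

# An update at step 21 resets the cap, so reminders can resume
print(reminder_steps([False] * 20 + [True] + [False] * 5))  # [5, 10, 15, 26]
```

Resetting `reminders` along with `quiet_steps` makes the cap apply to each silent stretch rather than to the whole run.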

## What you’ll notice

* **Display setting:** Under `"updates"`, any `thinking` block with text is a progress update. Under `"omitted"`, every `thinking` block is empty, so the loop would count steps with a progress update as silent.
* **A cap on reminders:** If the turn stays quiet, stop after two or three reminders. Claude Sonnet 5.5 can interpret frequent text after tool results as a prompt injection.
* **Nothing is removed:** Each reminder stays in `messages`, so the prompt cache keeps matching and later thinking blocks stay valid. For details, see [Rules and errors for turn-scoped messages](https://platform.claude.com/docs/en/build-with-claude/mid-conversation-system-messages#rules-and-errors-for-turn-scoped-messages).
* **Without turn-scoped messages:** Where they aren’t available, ask for regular updates in the system prompt. [Keep users informed during long turns](https://platform.claude.com/docs/en/build-with-claude/prompt-engineering/prompting-claude-fable-5-2#keep-users-informed-during-long-turns) gives the system prompt wording for Claude Fable 5.2.
* **Measured effect:** In Anthropic’s testing on Claude Opus 5.5, the reminder roughly halved the share of coding tasks with a long silent stretch. Cost didn’t change measurably.
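
Two of these points can be sketched in code: falling back to the system prompt, and checking that `messages` only grows. The helpers `request_options` and `extends` are hypothetical, and `FALLBACK_SYSTEM` is placeholder wording, not the wording from the linked prompting guide.

```python
import copy

UPDATES_BETA = "thinking-display-updates-2026-08-18"
CLEAR_AT_BETA = "mid-conversation-system-clear-at-2026-08-21"
# Placeholder wording: adapt it to your model and task
FALLBACK_SYSTEM = "During long tasks, tell the user what you're doing every few steps."


def request_options(turn_scoped: bool) -> dict:
    """Hypothetical helper: extra request arguments for each setup."""
    betas = [UPDATES_BETA]
    options = {"thinking": {"type": "adaptive", "display": "updates"}}
    if turn_scoped:
        betas.append(CLEAR_AT_BETA)
    else:
        options["system"] = FALLBACK_SYSTEM
    return {"betas": betas, **options}


def extends(previous: list[dict], current: list[dict]) -> bool:
    """Hypothetical helper: True if current starts with all of previous."""
    return current[: len(previous)] == previous


messages = [
    {"role": "user", "content": "Find out why app.py fails at startup."},
    {"role": "system", "content": "Send an update.", "clear_at": "next_user_message"},
]
sent = copy.deepcopy(messages)  # Snapshot of what the last request contained
reply = {"role": "assistant", "content": "Reading db.py now."}

print(extends(sent, messages + [reply]))  # True: the reminder is kept
print(extends(sent, messages[:1] + [reply]))  # False: the reminder was removed
```

With `request_options(False)`, pass the result to the request as keyword arguments and skip the step that appends the reminder.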