---
title: Streaming thinking summaries
url: https://platform.claude.com/docs/en/build-with-claude/thinking/examples/streaming-thinking-summaries
description: Show a summary of Claude's thinking as it arrives, and then the answer.
featureMetadata:
  status: stable
  zdr:
    eligibility: eligible
    note: Restrictions apply to [Covered Models](https://platform.claude.com/docs/en/manage-claude/api-and-data-retention#model-specific-data-retention-requirements).
  supportedModels:
    - claude-fable-5-2
    - claude-mythos-5-2
    - claude-fable-5-1
    - claude-mythos-5-1
    - claude-fable-5
    - claude-mythos-5
    - claude-mythos-preview
    - claude-opus-5-6
    - claude-opus-5-5
    - claude-opus-5
    - claude-sonnet-5-6
    - claude-sonnet-5-5
    - claude-sonnet-5
    - claude-haiku-5-5
    - claude-haiku-4-5-20251001
    - claude-opus-4-8
    - claude-opus-4-7
    - claude-opus-4-6
    - claude-sonnet-4-6
    - claude-opus-4-5-20251101
  supportedPlatforms:
    Claude API: stable
    Amazon Bedrock: stable
    Amazon Bedrock (bedrock-runtime): stable
    Claude Platform on AWS: stable
    Claude Models on Google Cloud (Anthropic managed): stable
    Claude Models on Google Cloud (Google managed): stable
    Microsoft Foundry: stable
---

Stream a summary of Claude’s [thinking](https://platform.claude.com/docs/en/build-with-claude/thinking) to show people how it reached the answer.

## Print thinking and text as they arrive

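The request sets `display` to `"summarized"` in the `thinking` field. In the SDK examples, the loop prints a label when each content block starts, then prints the text from `thinking_delta` and `text_delta` events as it arrives, so the summary and the answer appear under separate labels.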

<CodeGroup>
  ```bash cURL wrap
  # The token comes from ant auth login. A workload or key holder sends its own credential.
  curl -N https://api.anthropic.com/v1/messages \
    -H "Authorization: Bearer $(ant auth print-credentials --access-token)" \
    -H "anthropic-version: 2026-10-21" \
    -H "content-type: application/json" \
    -d '{
      "model": "claude-opus-5-6",
      "max_tokens": 16000,
      "stream": true,
      "thinking": {"type": "adaptive", "display": "summarized"},
      "messages": [{
        "role": "user",
        "content": "A $120 jacket is 25% off, and I have a $15 coupon. Sales tax is 8%. Which should the store apply first for the lowest total, and what do I pay?"
      }]
    }'
  ```

  ```bash CLI
  ant messages create --stream <<'YAML'
  model: claude-opus-5-6
  max_tokens: 16000
  thinking:
    type: adaptive
    display: summarized
  messages:
    - role: user
      content: >-
        A $120 jacket is 25% off, and I have a $15 coupon.
        Sales tax is 8%. Which should the store apply first for
        the lowest total, and what do I pay?
  YAML
  ```

  ```python Python
  import anthropic

  client = anthropic.Anthropic()

  prompt = (
      "A $120 jacket is 25% off, and I have a $15 coupon. "
      "Sales tax is 8%. Which should the store apply first for "
      "the lowest total, and what do I pay?"
  )

  with client.messages.stream(
      model="claude-opus-5-6",
      max_tokens=16000,
      thinking={"type": "adaptive", "display": "summarized"},
      messages=[{"role": "user", "content": prompt}],
  ) as stream:
      for event in stream:
          match event.type:
              case "content_block_start":
                  print(f"\n[{event.content_block.type}]")
              case "content_block_delta":
                  delta = event.delta
                  match delta.type:
                      case "thinking_delta":
                          print(delta.thinking, end="", flush=True)
                      case "text_delta":
                          print(delta.text, end="", flush=True)
  ```

  ```typescript TypeScript
  import Anthropic from "@anthropic-ai/sdk";

  const client = new Anthropic();

  const prompt =
    "A $120 jacket is 25% off, and I have a $15 coupon. " +
    "Sales tax is 8%. Which should the store apply first for " +
    "the lowest total, and what do I pay?";

  const stream = client.messages.stream({
    model: "claude-opus-5-6",
    max_tokens: 16000,
    thinking: { type: "adaptive", display: "summarized" },
    messages: [{ role: "user", content: prompt }]
  });

  for await (const event of stream) {
    switch (event.type) {
      case "content_block_start":
        console.log(`\n[${event.content_block.type}]`);
        break;
      case "content_block_delta":
        switch (event.delta.type) {
          case "thinking_delta":
            process.stdout.write(event.delta.thinking);
            break;
          case "text_delta":
            process.stdout.write(event.delta.text);
            break;
        }
        break;
    }
  }
  ```

  ```csharp C#
  using Anthropic;
  using Anthropic.Models.Messages;

  AnthropicClient client = new();

  var prompt =
      "A $120 jacket is 25% off, and I have a $15 coupon. "
      + "Sales tax is 8%. Which should the store apply first for "
      + "the lowest total, and what do I pay?";

  var parameters = new MessageCreateParams
  {
      Model = Model.ClaudeOpus5_6,
      MaxTokens = 16000,
      Thinking = new ThinkingConfigAdaptive
      {
          Display = Display.Summarized,
      },
      Messages = [new UserMessageParam { Content = prompt }],
  };

  var stream = client.Messages.CreateStreaming(parameters);
  await foreach (var streamEvent in stream)
  {
      if (streamEvent.TryPickContentBlockStart(out var start))
      {
          Console.WriteLine($"\n[{start.ContentBlock.Type.Raw()}]");
      }
      else if (streamEvent.TryPickContentBlockDelta(out var delta))
      {
          if (delta.Delta.TryPickThinking(out var thinking))
          {
              Console.Write(thinking.Thinking);
          }
          else if (delta.Delta.TryPickText(out var text))
          {
              Console.Write(text.Text);
          }
      }
  }
  ```

  ```go Go
  package main

  import (
  	"context"
  	"fmt"
  	"log"

  	"github.com/anthropics/anthropic-sdk-go/v2"
  )

  func main() {
  	client := anthropic.NewClient()

  	prompt := "A $120 jacket is 25% off, and I have a $15 coupon. " +
  		"Sales tax is 8%. Which should the store apply first for " +
  		"the lowest total, and what do I pay?"

  	thinking := anthropic.ThinkingConfigAdaptiveParam{
  		Display: anthropic.ThinkingConfigAdaptiveDisplaySummarized,
  	}
  	params := anthropic.MessageNewParams{
  		Model:     anthropic.ModelClaudeOpus5_6,
  		MaxTokens: 16000,
  		Thinking: anthropic.ThinkingConfigParamUnion{
  			OfAdaptive: &thinking,
  		},
  		Messages: []anthropic.MessageParam{
  			anthropic.NewUserMessage(anthropic.NewTextBlock(prompt)),
  		},
  	}
  	stream := client.Messages.NewStreaming(context.Background(), params)

  	for stream.Next() {
  		switch event := stream.Current().AsAny().(type) {
  		case anthropic.ContentBlockStartEvent:
  			// Label each block with its type when it starts.
  			fmt.Printf("\n[%s]\n", event.ContentBlock.Type)
  		case anthropic.ContentBlockDeltaEvent:
  			// Print thinking and text deltas as they arrive.
  			switch delta := event.Delta.AsAny().(type) {
  			case anthropic.ThinkingDelta:
  				fmt.Print(delta.Thinking)
  			case anthropic.TextDelta:
  				fmt.Print(delta.Text)
  			}
  		}
  	}
  	if err := stream.Err(); err != nil {
  		log.Fatal(err)
  	}
  }
  ```

  ```java Java
  import com.anthropic.client.AnthropicClient;
  import com.anthropic.client.okhttp.AnthropicOkHttpClient;
  import com.anthropic.models.messages.MessageCreateParams;
  import com.anthropic.models.messages.Model;
  import com.anthropic.models.messages.ThinkingConfigAdaptive;

  void main() {
      AnthropicClient client = AnthropicOkHttpClient.fromEnv();

      String prompt = "A $120 jacket is 25% off, and I have a $15 coupon. "
          + "Sales tax is 8%. Which should the store apply first for "
          + "the lowest total, and what do I pay?";

      MessageCreateParams params = MessageCreateParams.builder()
          .model(Model.CLAUDE_OPUS_5_6)
          .maxTokens(16000L)
          .thinking(ThinkingConfigAdaptive.builder()
              .display(ThinkingConfigAdaptive.Display.SUMMARIZED)
              .build())
          .addUserMessage(prompt)
          .build();

      try (var stream = client.messages().createStreaming(params)) {
          stream.stream().forEach(event -> {
              // Label each block with its type when it starts.
              event.contentBlockStart().ifPresent(start ->
                  IO.println("\n[" + start.contentBlock().type() + "]"));
              // Print thinking and text deltas as they arrive.
              event.contentBlockDelta().ifPresent(delta -> {
                  delta.delta().thinking().ifPresent(
                      thinking -> IO.print(thinking.thinking()));
                  delta.delta().text().ifPresent(text -> IO.print(text.text()));
              });
          });
      }
  }
  ```

  ```php PHP
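  <?php

  require_once __DIR__ . '/vendor/autoload.php';

  use Anthropic\Client;
  use Anthropic\Messages\Model;

  $client = new Client();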

  $prompt = 'A $120 jacket is 25% off, and I have a $15 coupon. '
      . 'Sales tax is 8%. Which should the store apply first for '
      . 'the lowest total, and what do I pay?';

  $stream = $client->messages->createStream(
      model: Model::CLAUDE_OPUS_5_6,
      maxTokens: 16000,
      thinking: ['type' => 'adaptive', 'display' => 'summarized'],
      messages: [['role' => 'user', 'content' => $prompt]],
  );

  foreach ($stream as $event) {
      switch (true) {
          case $event instanceof \Anthropic\Messages\RawContentBlockStartEvent:
              echo "\n[{$event->contentBlock->type}]\n";
              break;
          case $event instanceof \Anthropic\Messages\RawContentBlockDeltaEvent:
              switch (true) {
                  case $event->delta instanceof \Anthropic\Messages\ThinkingDelta:
                      echo $event->delta->thinking;
                      break;
                  case $event->delta instanceof \Anthropic\Messages\TextDelta:
                      echo $event->delta->text;
                      break;
              }
              break;
      }
  }
  ```

  ```ruby Ruby
  require "anthropic"

  client = Anthropic::Client.new

  prompt = "A $120 jacket is 25% off, and I have a $15 coupon. " \
    "Sales tax is 8%. Which should the store apply first for " \
    "the lowest total, and what do I pay?"

  stream = client.messages.stream(
    model: Anthropic::Model::CLAUDE_OPUS_5_6,
    max_tokens: 16_000,
    thinking: {type: :adaptive, display: :summarized},
    messages: [{role: "user", content: prompt}]
  )

  stream.each do |event|
    case event
    when Anthropic::Models::RawContentBlockStartEvent
      puts "\n[#{event.content_block.type}]"
    when Anthropic::Streaming::ThinkingEvent
      print event.thinking
    when Anthropic::Streaming::TextEvent
      print event.text
    end
  end
  ```

  ```rust Rust
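  // Run this inside an async function that returns a Result.
  // Imports for the SDK types are not shown.
  use std::io::{stdout, Write};

  let client = Client::from_env()?;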

  let prompt = "A $120 jacket is 25% off, and I have a $15 coupon. \
      Sales tax is 8%. Which should the store apply first for \
      the lowest total, and what do I pay?";

  let thinking = ThinkingConfigAdaptive::new().display(ThinkingDisplayMode::Summarized);
  let params = MessageCreateParams::builder()
      .model(Model::ClaudeOpus5_6)
      .max_tokens(16_000)
      .thinking(thinking)
      .messages([MessageParam::user(prompt)])
      .build();

  let mut stream = client.messages().create_stream(params).await?;
  while let Some(event) = stream.try_next().await? {
      match event {
          MessageStreamEvent::ContentBlockStart(event) => {
              println!("\n[{}]", event.content_block.kind());
          }
          MessageStreamEvent::ContentBlockDelta(event) => match event.delta {
              ContentBlockDelta::Thinking(delta) => {
                  print!("{}", delta.thinking)
              }
              ContentBlockDelta::Text(delta) => {
                  print!("{}", delta.text)
              }
              _ => {}
          },
          _ => {}
      }
      stdout().flush()?;
  }
  ```
</CodeGroup>
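
The cURL example has no loop, so it prints the raw server-sent events. The following is a minimal sketch of how the same labeling could work without an SDK, assuming each event arrives as JSON on one `data:` line. The `render` function is hypothetical, and the sample lines are hand-written and shortened, not captured from the API.

```python Python
import json


def render(lines):
    """Hypothetical helper: yield printable text for raw event-stream lines."""
    for line in lines:
        # Assumption: each event's JSON sits on a single "data:" line.
        if not line.startswith("data:"):
            continue
        event = json.loads(line[len("data:"):])
        if event["type"] == "content_block_start":
            # Label each block with its type when it starts.
            yield f"\n[{event['content_block']['type']}]\n"
        elif event["type"] == "content_block_delta":
            delta = event["delta"]
            if delta["type"] == "thinking_delta":
                yield delta["thinking"]
            elif delta["type"] == "text_delta":
                yield delta["text"]


# Hand-written sample lines with most fields left out.
sample = [
    "event: content_block_start",
    'data: {"type": "content_block_start", "content_block": {"type": "thinking"}}',
    'data: {"type": "content_block_delta", "delta": {"type": "thinking_delta", "thinking": "Compare both orders."}}',
    'data: {"type": "content_block_start", "content_block": {"type": "text"}}',
    'data: {"type": "content_block_delta", "delta": {"type": "text_delta", "text": "Discount first."}}',
]

for piece in render(sample):
    print(piece, end="", flush=True)
```

To try it on a live response, pass `sys.stdin` instead of `sample` and pipe the cURL output into the script. The sketch skips every other event type, so add error handling before relying on it.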

## Result

The SDK examples print a label when each block starts. This output is an illustration, so your summary and answer will be worded differently.

```text Output wrap
[thinking]
Compare both orders. Discount first gives $75.00, and coupon first gives $78.75. Add 8% tax to the lower one.
[text]
**Apply the 25% discount first, then the $15 coupon.** You'll pay **$81.00**. ...
```
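
To check the figures in this output, here is a small sketch of the arithmetic. It assumes that tax applies after both the discount and the coupon, and the variable names are illustrative.

```python Python
from decimal import Decimal

price = Decimal("120")
discount = Decimal("0.25")
coupon = Decimal("15")
tax = Decimal("0.08")

# Subtotal for each order of reductions.
discount_first = price * (1 - discount) - coupon
coupon_first = (price - coupon) * (1 - discount)

# Assumption: tax applies to the subtotal after both reductions.
total = min(discount_first, coupon_first) * (1 + tax)

print(f"{discount_first:.2f} {coupon_first:.2f} {total:.2f}")  # 75.00 78.75 81.00
```

Applying the coupon first costs more because the 25% discount then applies to a smaller price. The gap before tax is 25% of the coupon, or $3.75.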

## What you’ll notice

* **The thinking block is optional:** Claude can skip thinking, and the stream then starts with a text block.
* **Thinking comes in bursts:** The summary can arrive in large chunks, with pauses between them.
* **Some summaries arrive late:** On Claude Opus 5.6 and Claude Sonnet 5.6, the [summary arrives after the reasoning ends](https://platform.claude.com/docs/en/build-with-claude/thinking/reference/blocks#summaries-that-dont-stream), so the code prints it after a pause. To show status during the pause, use [thinking titles](https://platform.claude.com/docs/en/build-with-claude/thinking/titles).
* **The signature comes last:** To continue the conversation, build the final message with the SDK’s helper so that it keeps the thinking block’s signature. For the event order, see [Thinking block streaming](https://platform.claude.com/docs/en/build-with-claude/thinking/reference/blocks#streaming) in the Thinking blocks reference.
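
The printing loops ignore the signature, so their output alone isn’t enough to send back. The following rough sketch shows the kind of work a helper does to rebuild the blocks, assuming the signature arrives whole in one `signature_delta` event. The `collect_blocks` function is hypothetical, it handles only thinking and text blocks, and the sample events and signature are made up.

```python Python
def collect_blocks(events):
    """Hypothetical helper: rebuild content blocks from stream events."""
    blocks = {}
    for event in events:
        if event["type"] == "content_block_start":
            # Copy the block so the original event is left unchanged.
            blocks[event["index"]] = dict(event["content_block"])
        elif event["type"] == "content_block_delta":
            block = blocks[event["index"]]
            delta = event["delta"]
            if delta["type"] == "thinking_delta":
                block["thinking"] = block.get("thinking", "") + delta["thinking"]
            elif delta["type"] == "text_delta":
                block["text"] = block.get("text", "") + delta["text"]
            elif delta["type"] == "signature_delta":
                # Assumption: the signature arrives whole in one event.
                block["signature"] = delta["signature"]
    return [blocks[index] for index in sorted(blocks)]


def start(index, block):
    """Build a sample content_block_start event."""
    return {"type": "content_block_start", "index": index, "content_block": block}


def delta(index, payload):
    """Build a sample content_block_delta event."""
    return {"type": "content_block_delta", "index": index, "delta": payload}


# Made-up events; "example-signature" is a placeholder value.
events = [
    start(0, {"type": "thinking", "thinking": ""}),
    delta(0, {"type": "thinking_delta", "thinking": "Compare "}),
    delta(0, {"type": "thinking_delta", "thinking": "both orders."}),
    delta(0, {"type": "signature_delta", "signature": "example-signature"}),
    start(1, {"type": "text", "text": ""}),
    delta(1, {"type": "text_delta", "text": "Discount first."}),
]

assistant_turn = {"role": "assistant", "content": collect_blocks(events)}
print(assistant_turn)
```

Because the sketch keys blocks by `index`, it also works when Claude skips thinking and the first block is text. In real code, prefer the SDK’s helper, such as `stream.get_final_message()` in Python.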

## More on thinking

<CardGroup cols={2}>
  <Card title="Thinking" icon="brain" href="https://platform.claude.com/docs/en/build-with-claude/thinking">
    Let Claude reason through a problem before it answers, and choose how much of that reasoning you see.
  </Card>

  <Card title="Pricing" icon="coins" href="https://platform.claude.com/docs/en/build-with-claude/thinking/pricing">
    How thinking tokens are billed, where the response reports them, and how to limit what thinking costs.
  </Card>

  <Card title="Troubleshooting" icon="tool" href="https://platform.claude.com/docs/en/build-with-claude/thinking-troubleshooting">
    Fix empty or missing thinking blocks, cut-off answers, lost cache hits, and errors about thinking blocks.
  </Card>

  <Card title="FAQ" icon="help" href="https://platform.claude.com/docs/en/build-with-claude/thinking/faq">
    Short answers about what thinking shows, what it costs, and what to store and send back.
  </Card>
</CardGroup>

## Reference

<CardGroup cols={2}>
  <Card title="Thinking configuration" icon="file" href="https://platform.claude.com/docs/en/build-with-claude/thinking/reference/configuration">
    The `thinking` field, what each model does with each value, display defaults, and the limits that apply with thinking.
  </Card>

  <Card title="Thinking blocks" icon="file" href="https://platform.claude.com/docs/en/build-with-claude/thinking/reference/blocks">
    The thinking and redacted thinking blocks in a response, their summaries and signatures, how they stream, and how to send them back.
  </Card>

  <Card title="Thinking with tool use" icon="file" href="https://platform.claude.com/docs/en/build-with-claude/thinking/reference/tool-use">
    How thinking works in a tool loop: the blocks to send back, changes during a turn, tool choice, and where thinking appears.
  </Card>

  <Card title="Thinking context and caching" icon="file" href="https://platform.claude.com/docs/en/build-with-claude/thinking/reference/context-and-caching">
    Which earlier thinking blocks each model keeps, how thinking counts against the context window, and what invalidates the prompt cache.
  </Card>
</CardGroup>

## More examples

<CardGroup cols={2}>
  <Card title="Build an agent that thinks across tool calls" icon="graduation-cap" href="https://platform.claude.com/docs/en/build-with-claude/thinking/examples/think-with-tools-across-turns">
    Build a small inventory agent that reasons between tool calls and keeps its reasoning from one turn to the next.
  </Card>
</CardGroup>