---
title: Thinking examples
url: https://platform.claude.com/docs/en/build-with-claude/thinking/examples
description: See thinking in use through samples and their results.
---

<CardGroup cols={2}>
  <Card title="Streaming thinking summaries" icon="lightbulb" href="https://platform.claude.com/docs/en/build-with-claude/thinking/examples/streaming-thinking-summaries">
    Show a summary of Claude’s thinking as it streams in, then show the answer.
  </Card>

  <Card title="Build an agent that thinks across tool calls" icon="graduation-cap" href="https://platform.claude.com/docs/en/build-with-claude/thinking/examples/think-with-tools-across-turns">
    Build a small inventory agent that reasons between tool calls and keeps its reasoning from one turn to the next.
  </Card>

  <Card title="Reminding a quiet agent to send progress updates" icon="message" href="https://platform.claude.com/docs/en/build-with-claude/thinking/examples/reminding-a-quiet-agent-to-send-progress-updates">
    Count silent tool-calling steps, then send a turn-scoped system message that asks Claude for an update.
  </Card>

  <Card title="Comparing effort levels" icon="chart" href="https://platform.claude.com/docs/en/build-with-claude/thinking/examples/comparing-effort-levels">
    Send the same prompt at every effort level, then compare token usage and response time.
  </Card>

  <Card title="Reading the requests of a Messages API tool loop" icon="code" href="https://platform.claude.com/docs/en/build-with-claude/thinking/examples/reading-the-requests-of-a-tool-loop">
    Follow the two requests and responses behind one tool call, field by field.
  </Card>

  <Card title="Work with thinking blocks" icon="book" href="https://platform.claude.com/cookbook/extended-thinking-extended-thinking">
    Use adaptive thinking, read and stream Claude’s reasoning, and count the tokens it uses.
  </Card>

  <Card title="Use thinking with tools" icon="book" href="https://platform.claude.com/cookbook/extended-thinking-extended-thinking-with-tool-use">
    Combine adaptive thinking with one or more tool calls, and pass thinking blocks back correctly.
  </Card>
</CardGroup>
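
Several of these examples share one step: after Claude calls a tool, the next request passes its thinking blocks back along with the tool result. The following is a minimal offline sketch of how that second request's `messages` list could be assembled, assuming content blocks are plain dictionaries. The `build_followup_messages` helper, the `check_stock` tool, and all sample values (the ID, SKU, thinking text, and signature) are hypothetical placeholders, not output from a real request.

```python
from typing import Any, Callable

Block = dict[str, Any]


def build_followup_messages(
    messages: list[Block],
    assistant_content: list[Block],
    run_tool: Callable[[str, Block], str],
) -> list[Block]:
    """Hypothetical helper: build the messages for the request after a tool call."""
    # Run each requested tool and tie its result to the matching tool_use ID.
    tool_results = [
        {
            "type": "tool_result",
            "tool_use_id": block["id"],
            "content": run_tool(block["name"], block["input"]),
        }
        for block in assistant_content
        if block["type"] == "tool_use"
    ]
    if not tool_results:
        raise ValueError("The assistant turn contains no tool_use blocks.")

    return [
        *messages,
        # Pass the assistant turn back unfiltered, so thinking blocks stay intact.
        {"role": "assistant", "content": assistant_content},
        {"role": "user", "content": tool_results},
    ]


def run_tool(name: str, tool_input: Block) -> str:
    """Hypothetical dispatcher with a single made-up inventory tool."""
    if name == "check_stock":
        return f"{tool_input['sku']}: 12 in stock"  # placeholder result
    raise KeyError(f"Unknown tool: {name}")


first_request = [{"role": "user", "content": "Is SKU-1 in stock?"}]

# Assumption: placeholder content shaped like a response with thinking and a tool call.
first_response_content = [
    {"type": "thinking", "thinking": "placeholder", "signature": "placeholder"},
    {
        "type": "tool_use",
        "id": "placeholder_id",
        "name": "check_stock",
        "input": {"sku": "SKU-1"},
    },
]

second_request = build_followup_messages(
    first_request, first_response_content, run_tool
)
print([message["role"] for message in second_request])
# ['user', 'assistant', 'user']
```

The sketch reuses the assistant content as a whole instead of copying out only the `tool_use` blocks, so the thinking block reaches the second request unchanged and in its original position.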
