---
title: Progress updates reference
url: https://platform.claude.com/docs/en/build-with-claude/thinking/progress-updates/reference
description: Which models write progress updates, where the blocks sit, how they stream, and how to handle responses that stop early.
featureMetadata:
  status: beta
  betaHeader: thinking-display-updates-2026-08-18
  zdr:
    eligibility: eligible
    note: Restrictions apply to [Covered Models](https://platform.claude.com/docs/en/manage-claude/api-and-data-retention#model-specific-data-retention-requirements).
  supportedModels:
    - claude-fable-5-2
    - claude-mythos-5-2
    - claude-fable-5-1
    - claude-mythos-5-1
    - claude-fable-5
    - claude-opus-5-6
    - claude-opus-5-5
    - claude-sonnet-5-6
    - claude-sonnet-5-5
  supportedPlatforms:
    Claude API: beta
    Amazon Bedrock: beta
    Amazon Bedrock (bedrock-runtime):
      availability: beta
      note: Send the beta in the `anthropic_beta` array of the request body.
    Claude Platform on AWS: beta
    Claude Models on Google Cloud (Anthropic managed): beta
    Claude Models on Google Cloud (Google managed): beta
    Microsoft Foundry: beta
---

## Models

The [supported models](https://platform.claude.com/docs/en/build-with-claude/thinking/progress-updates#feature-availability) write progress updates as `thinking` blocks. Other models write these notes as `text` blocks.

On Claude Opus 5.6, Claude Sonnet 5.6, and Claude Sonnet 5.5, notes longer than a sentence or two are progress updates, and shorter remarks stay `text`.
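
Because a note can arrive as either block type, an interface that shows Claude’s progress may need to read both. This minimal sketch assumes that the request set `display: "updates"`, so any `thinking` block with text is an update. The `visible_text` helper and the sample blocks are hypothetical.

```python
def visible_text(content: list[dict]) -> list[str]:
    """Return the text to show the user, in block order (hypothetical helper)."""
    shown = []
    for block in content:
        if block["type"] == "text":
            # Short remarks and ordinary replies arrive as text blocks.
            shown.append(block["text"])
        elif block["type"] == "thinking" and block["thinking"]:
            # Assumption: display is "updates", so this text is a progress update.
            shown.append(block["thinking"])
    return shown


# Hypothetical sample content.
sample = [
    {"type": "text", "text": "On it."},
    {"type": "thinking", "thinking": "", "signature": "sig-a"},
    {"type": "thinking", "thinking": "Reading session.py next.", "signature": "sig-b"},
    {"type": "tool_use", "id": "toolu_a", "name": "read_file", "input": {"path": "session.py"}},
]
print(visible_text(sample))  # ['On it.', 'Reading session.py next.']
```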

## Settings that return the text

The default `display` value on these models is `"omitted"`, which leaves progress update blocks empty. [Display values](https://platform.claude.com/docs/en/build-with-claude/thinking/reference/configuration#display-values), in Thinking configuration, lists the text that each value returns.

* With `display: "updates"` and the `thinking-display-updates-2026-08-18` beta, every `thinking` block that has text is a progress update.
* With `type: "between_tools"` on Claude Sonnet 5.5, the same holds without the beta, and the response has no reasoning blocks.
* With `display: "summarized"`, updates have text, but nothing distinguishes them from reasoning blocks.
* With `display: "titles"`, an update block has at most one [thinking title](https://platform.claude.com/docs/en/build-with-claude/thinking/titles).
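
These rules can be sketched as a lookup from your settings to what the text of a `thinking` block means. The `thinking_text_kind` helper and its labels are hypothetical. `type` and `display` sit in one settings object, and `display` with `"between_tools"` returns a 400 error.

```python
# Hypothetical labels for what a thinking block's text holds under each display value.
KIND_BY_DISPLAY = {
    "omitted": "empty",
    "updates": "update",
    "summarized": "update or reasoning",
    "titles": "title",
}


def thinking_text_kind(settings: dict) -> str:
    """Describe the text of a thinking block for these settings (hypothetical helper)."""
    # "between_tools" is sent without display; sending both returns a 400 error.
    if settings.get("type") == "between_tools":
        return "update"
    # "omitted" is the default display value on these models.
    return KIND_BY_DISPLAY[settings.get("display", "omitted")]


print(thinking_text_kind({"display": "updates"}))  # update
print(thinking_text_kind({}))  # empty
```

Only the settings that map to `"update"` let you show a block’s text as a progress update without also showing reasoning.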

Without the beta, `"updates"` returns the same 400 `invalid_request_error` as an unknown `display` value. To send the beta on a cloud platform, see [Beta headers](https://platform.claude.com/docs/en/api/beta-headers).
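
One way to avoid that error is to set the `display` value and the beta in the same place. This sketch covers only the Claude API and Amazon Bedrock (bedrock-runtime). It assumes that `display` goes in the request’s `thinking` object and that the Claude API reads betas from a comma-separated `anthropic-beta` header. The `enable_updates` helper is hypothetical.

```python
BETA = "thinking-display-updates-2026-08-18"


def enable_updates(headers: dict, body: dict, bedrock_runtime: bool = False) -> tuple[dict, dict]:
    """Return copies of headers and body with updates turned on (hypothetical helper)."""
    headers = dict(headers)
    # Assumption: display lives in the "thinking" object. Other keys there are kept.
    body = {**body, "thinking": {**body.get("thinking", {}), "display": "updates"}}
    if bedrock_runtime:
        # bedrock-runtime takes the beta in the anthropic_beta array of the body.
        body["anthropic_beta"] = [*body.get("anthropic_beta", []), BETA]
    else:
        # Assumption: several betas share one comma-separated header.
        existing = headers.get("anthropic-beta")
        headers["anthropic-beta"] = f"{existing},{BETA}" if existing else BETA
    return headers, body


api_headers, api_body = enable_updates({}, {"max_tokens": 16000, "thinking": {"type": "adaptive"}})
print(api_headers, api_body)
```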

## Block placement

* An update is its own `thinking` block, with its own signature.
* It comes right before the `tool_use` or `server_tool_use` block that it introduces, after any reasoning block.
* Each tool call has at most one update before it, and Claude can skip the update for any call.
* Updates appear with or without [interleaved thinking](https://platform.claude.com/docs/en/build-with-claude/thinking/interleaved), and a response can have both updates and interleaved reasoning.
* An update block can be empty with any `display` value. Show nothing for an empty block.

```json Response wrap
{
  "content": [
    {
      "type": "thinking",
      "thinking": "",
      "signature": "EqMBCkYICxIM..."
    },
    {
      "type": "thinking",
      "thinking": "Tokens in auth.py last an hour. Checking whether session.py refreshes them.",
      "signature": "Es8CCkYICxIM..."
    },
    {
      "type": "tool_use",
      "id": "toolu_01A09q90qw90lq917835lq9",
      "name": "read_file",
      "input": { "path": "session.py" }
    }
  ]
}
```
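
Because an update comes right before the tool call that it introduces, you can pair the two by looking one block back. This minimal sketch assumes `display: "updates"` and runs on the response above. The `updates_by_tool_call` helper is hypothetical.

```python
TOOL_TYPES = {"tool_use", "server_tool_use"}


def updates_by_tool_call(content: list[dict]) -> dict[str, str]:
    """Map each tool call ID to the update before it (hypothetical helper)."""
    updates = {}
    for previous, block in zip(content, content[1:]):
        # Assumption: display is "updates", so thinking text is never reasoning.
        # Calls with a skipped or empty update are left out of the result.
        if block["type"] in TOOL_TYPES and previous["type"] == "thinking" and previous["thinking"]:
            updates[block["id"]] = previous["thinking"]
    return updates


content = [
    {"type": "thinking", "thinking": "", "signature": "EqMBCkYICxIM..."},
    {
        "type": "thinking",
        "thinking": "Tokens in auth.py last an hour. Checking whether session.py refreshes them.",
        "signature": "Es8CCkYICxIM...",
    },
    {
        "type": "tool_use",
        "id": "toolu_01A09q90qw90lq917835lq9",
        "name": "read_file",
        "input": {"path": "session.py"},
    },
]
print(updates_by_tool_call(content))
```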

## Text and billing

* The text that you receive is a summary of the note that Claude wrote, normally a sentence or two. Don’t depend on its length.
* When you send an update block back in a later request, Claude gets the full note, not the summary.
* The note counts toward `usage.output_tokens` at its full length. It isn’t part of `thinking_tokens`.
* Because update text is a summary, it can’t carry exact wording. When Claude has to show exact text during a turn, such as code, give it a tool that sends the user a message.
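
A tool that sends the user a message might look like this sketch. The tool name `send_user_message`, its `message` field, the result text, and the `handle_send_user_message` handler are all hypothetical.

```python
# Hypothetical tool definition: the name and the "message" field are illustrative.
SEND_USER_MESSAGE = {
    "name": "send_user_message",
    "description": "Show the user a message word for word, such as a code snippet.",
    "input_schema": {
        "type": "object",
        "properties": {"message": {"type": "string", "description": "Exact text to show."}},
        "required": ["message"],
    },
}


def handle_send_user_message(tool_use: dict, show=print) -> dict:
    """Show the exact text, then return the tool_result block (hypothetical handler)."""
    show(tool_use["input"]["message"])
    return {
        "type": "tool_result",
        "tool_use_id": tool_use["id"],
        "content": "Message shown to the user.",
    }


# Hypothetical tool call from Claude.
call = {
    "type": "tool_use",
    "id": "toolu_a",
    "name": "send_user_message",
    "input": {"message": "token.refresh()"},
}
result = handle_send_user_message(call)  # prints token.refresh()
```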

## Streaming

An update streams as `thinking_delta` events, then a `signature_delta`, before the tool call’s block opens. With `"updates"`, treat a block as an update once one of its deltas has text. A pause of several seconds before an update is normal.

```sse Stream with display updates wrap
event: content_block_start
data: {"type":"content_block_start","index":1,"content_block":{"type":"thinking","thinking":"","signature":""}}

event: content_block_delta
data: {"type":"content_block_delta","index":1,"delta":{"type":"thinking_delta","thinking":"Tokens in auth.py last an hour. Checking whether session.py refreshes them."}}

event: content_block_delta
data: {"type":"content_block_delta","index":1,"delta":{"type":"signature_delta","signature":"Es8CCkYICxIM..."}}

event: content_block_stop
data: {"type":"content_block_stop","index":1}

event: content_block_start
data: {"type":"content_block_start","index":2,"content_block":{"type":"tool_use","id":"toolu_01A09q90qw90lq917835lq9","name":"read_file","input":{}}}
```
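
To show an update as it arrives, you can watch for `thinking_delta` events that have text. This minimal sketch assumes `display: "updates"` and one JSON object per `data:` line, as in the stream above. The `stream_update_text` helper and the shortened sample lines are hypothetical.

```python
import json
from collections.abc import Iterable, Iterator


def stream_update_text(lines: Iterable[str]) -> Iterator[tuple[int, str]]:
    """Yield (block index, text) for each piece of an update (hypothetical helper)."""
    for line in lines:
        # Assumption: each data line holds one complete JSON event.
        if not line.startswith("data:"):
            continue
        event = json.loads(line[len("data:"):])
        if event["type"] != "content_block_delta":
            continue
        delta = event["delta"]
        # Assumption: display is "updates", so a delta with text marks its block as an update.
        if delta["type"] == "thinking_delta" and delta["thinking"]:
            yield event["index"], delta["thinking"]


# Hypothetical, shortened stream.
stream = [
    "event: content_block_delta",
    'data: {"type":"content_block_delta","index":1,'
    '"delta":{"type":"thinking_delta","thinking":"Checking session.py."}}',
    "",
    "event: content_block_delta",
    'data: {"type":"content_block_delta","index":1,'
    '"delta":{"type":"signature_delta","signature":"Es8CCkYICxIM..."}}',
    "",
    "event: content_block_stop",
    'data: {"type":"content_block_stop","index":1}',
]
for index, text in stream_update_text(stream):
    print(index, text)  # 1 Checking session.py.
```

The block index lets you append later pieces to the same update in your interface.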

## Responses that stop early

A response can stop on `max_tokens`, `model_context_window_exceeded`, or `stop_sequence` shortly after a tool call or result. Its last block can then be an update that stands in for the unfinished work. With [Resumable Messages](https://platform.claude.com/docs/en/build-with-claude/resumption) turned on, the response has no such block.

* With `"updates"` or `"summarized"`, the block’s text is exactly `This part of the response was interrupted before it finished.` With `"titles"`, it’s the same text followed by a newline. With `"omitted"`, it’s empty.
* To continue, send the assistant message back unchanged, and add a `user` message with a `tool_result` for each `tool_use` block in it.
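
Both steps can be sketched as follows. The `ends_with_stand_in` and `continue_messages` helpers and the `run_tool` callback are hypothetical.

```python
INTERRUPTED = "This part of the response was interrupted before it finished."
EARLY_STOPS = {"max_tokens", "model_context_window_exceeded", "stop_sequence"}


def ends_with_stand_in(response: dict) -> bool:
    """Check whether the last block is the stand-in update (hypothetical helper)."""
    content = response["content"]
    if response["stop_reason"] not in EARLY_STOPS or not content:
        return False
    last = content[-1]
    # Dropping one trailing newline also matches the "titles" form of the text.
    return last["type"] == "thinking" and last["thinking"].removesuffix("\n") == INTERRUPTED


def continue_messages(messages: list[dict], response: dict, run_tool) -> list[dict]:
    """Build the messages for the next request (hypothetical helper)."""
    results = [
        {"type": "tool_result", "tool_use_id": block["id"], "content": run_tool(block)}
        for block in response["content"]
        if block["type"] == "tool_use"
    ]
    return [
        *messages,
        # Send the assistant content back unchanged, including the stand-in block.
        {"role": "assistant", "content": response["content"]},
        # One tool_result for each tool_use block.
        {"role": "user", "content": results},
    ]


# Hypothetical response that stopped early.
response = {
    "stop_reason": "max_tokens",
    "content": [
        {"type": "tool_use", "id": "toolu_a", "name": "read_file", "input": {"path": "session.py"}},
        {"type": "thinking", "thinking": INTERRUPTED, "signature": "sig-a"},
    ],
}
print(ends_with_stand_in(response))  # True
next_messages = continue_messages([], response, run_tool=lambda block: "file contents")
```

With `"omitted"`, the block is empty, so the text check can’t find it. Continuing the conversation doesn’t depend on that check.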

## How often Claude writes them

Claude writes fewer updates at higher [effort](https://platform.claude.com/docs/en/build-with-claude/effort) and in long chains of tool calls. To get more, ask for them in the system prompt, or follow [Reminding a quiet agent to send progress updates](https://platform.claude.com/docs/en/build-with-claude/thinking/examples/reminding-a-quiet-agent-to-send-progress-updates).
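
To decide when a reminder is due, you can count the latest tool-calling steps that showed the user nothing. This sketch isn’t the code from the linked example. It assumes `display: "updates"`, and the `silent_steps` helper and the `REMIND_AFTER` threshold are hypothetical.

```python
TOOL_TYPES = {"tool_use", "server_tool_use"}
REMIND_AFTER = 3  # Hypothetical threshold. Tune it for your agent.


def silent_steps(messages: list[dict]) -> int:
    """Count the latest assistant messages that only call tools (hypothetical helper)."""
    count = 0
    for message in reversed(messages):
        if message["role"] != "assistant":
            continue
        content = message["content"]
        if isinstance(content, str):
            break  # A plain text reply isn't silent.
        calls_tool = any(block["type"] in TOOL_TYPES for block in content)
        # Assumption: display is "updates", so thinking text is a progress update.
        spoke = any(
            block["type"] == "text" or (block["type"] == "thinking" and block["thinking"])
            for block in content
        )
        if spoke or not calls_tool:
            break
        count += 1
    return count


# Hypothetical history: three tool calls with no update.
step = [
    {"role": "assistant", "content": [{"type": "tool_use", "id": "t", "name": "read_file", "input": {}}]},
    {"role": "user", "content": [{"type": "tool_result", "tool_use_id": "t", "content": "ok"}]},
]
history = [{"role": "user", "content": "Fix the login bug."}, *step, *step, *step]
print(silent_steps(history) >= REMIND_AFTER)  # True
```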

## More on progress updates

<CardGroup cols={2}>
  <Card title="Progress updates" icon="message" href="https://platform.claude.com/docs/en/build-with-claude/thinking/progress-updates">
    Show the short notes that Claude writes between tool calls, and keep its reasoning hidden.
  </Card>
</CardGroup>

## Examples

<CardGroup cols={2}>
  <Card title="Reminding a quiet agent to send progress updates" icon="message" href="https://platform.claude.com/docs/en/build-with-claude/thinking/examples/reminding-a-quiet-agent-to-send-progress-updates">
    Count silent tool-calling steps, and send a turn-scoped system message that asks Claude for an update.
  </Card>
</CardGroup>