---
title: Thinking blocks
url: https://platform.claude.com/docs/en/build-with-claude/thinking/reference/blocks
description: The thinking and redacted thinking blocks in a response, their summaries and signatures, how they stream, and how to send them back.
featureMetadata:
  status: stable
  zdr:
    eligibility: eligible
    note: Restrictions apply to [Covered Models](https://platform.claude.com/docs/en/manage-claude/api-and-data-retention#model-specific-data-retention-requirements).
  supportedModels:
    - claude-fable-5-2
    - claude-mythos-5-2
    - claude-fable-5-1
    - claude-mythos-5-1
    - claude-fable-5
    - claude-mythos-5
    - claude-mythos-preview
    - claude-opus-5-6
    - claude-opus-5-5
    - claude-opus-5
    - claude-sonnet-5-6
    - claude-sonnet-5-5
    - claude-sonnet-5
    - claude-haiku-5-5
    - claude-haiku-4-5-20251001
    - claude-opus-4-8
    - claude-opus-4-7
    - claude-opus-4-6
    - claude-sonnet-4-6
    - claude-opus-4-5-20251101
  supportedPlatforms:
    Claude API: stable
    Amazon Bedrock: stable
    Amazon Bedrock (bedrock-runtime): stable
    Claude Platform on AWS: stable
    Claude Models on Google Cloud (Anthropic managed): stable
    Claude Models on Google Cloud (Google managed): stable
    Microsoft Foundry: stable
---

## Block fields

(See `thinking_block` on `messages` in [the API reference](https://platform.claude.com/docs/en/api/messages#thinking_block).)

* When Claude thinks, thinking blocks come first in `content`, ahead of `text` and `tool_use` blocks. With server tools, more thinking blocks can follow a tool result in the same response.
* A response can have no thinking blocks, one, or several in a row.
* A block holds either reasoning or one [progress update](https://platform.claude.com/docs/en/build-with-claude/thinking/progress-updates).
* `thinking` can be an empty string with any `display` value. The block is still valid if it has a signature.
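
Because the number and position of thinking blocks vary, code that reads `content` should check each block’s type instead of its index. The following is a minimal sketch, assuming that blocks are plain dictionaries parsed from the JSON response. The `read_content` helper and the sample values are hypothetical.

```python
from typing import Any


def read_content(content: list[dict[str, Any]]) -> tuple[list[str], str]:
    """Hypothetical helper: return (non-empty thinking texts, answer text)."""
    notes: list[str] = []
    answer: list[str] = []
    for block in content:
        if block["type"] == "thinking":
            # An empty string is valid, so skip it for display only.
            if block["thinking"]:
                notes.append(block["thinking"])
        elif block["type"] == "text":
            answer.append(block["text"])
    return notes, "".join(answer)


# Hypothetical response content: two thinking blocks in a row, one of them empty.
sample = [
    {"type": "thinking", "thinking": "", "signature": "sig-a"},
    {"type": "thinking", "thinking": "Add the tax.", "signature": "sig-b"},
    {"type": "text", "text": "The total is 11."},
]
notes, answer = read_content(sample)
```

The helper only reads the blocks, so the original list stays intact for the next request.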

## Summaries

With `display` set to `"summarized"`, `thinking` holds a summary, not the raw thinking.

* A different model writes the summary, and the thinking model never receives it.
* The summary keeps the key ideas. Depending on the model, it streams while Claude thinks or [arrives after the reasoning ends](https://platform.claude.com/docs/en/build-with-claude/thinking/reference/blocks#summaries-that-dont-stream).
* On Claude Opus 4.6, Claude Sonnet 4.6, Claude Opus 4.5, and Claude Haiku 4.5, the first few lines are more detailed than the rest.
* The output token count covers the full thinking, not the summary. [Thinking pricing](https://platform.claude.com/docs/en/build-with-claude/thinking/pricing#how-usage-is-counted) shows the usage fields.

## Signatures

`signature` holds the full thinking, encrypted. The API uses it to verify that Claude wrote the block and to restore the reasoning on later requests.

* It’s opaque, so don’t parse it or depend on its length.
* It’s the same for every `display` value.
* It works across platforms. Blocks from some models work only in the account that produced them or a linked one, as [Preserved thinking](https://platform.claude.com/docs/en/build-with-claude/preserved-thinking) describes.
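
One way to treat the signature as opaque is to store each turn verbatim and make a separate copy for display. This sketch assumes that you keep turns as JSON text. The helper names and the signature value are hypothetical.

```python
import json
from typing import Any

Block = dict[str, Any]


def save_turn(content: list[Block]) -> str:
    """Hypothetical helper: serialize every block, signature included."""
    return json.dumps(content)


def load_turn(stored: str) -> list[Block]:
    """Hypothetical helper: restore the blocks to send back."""
    return json.loads(stored)


def display_copy(content: list[Block]) -> list[Block]:
    """Hypothetical helper: copy the blocks without signatures, for UI use only."""
    return [
        {key: value for key, value in block.items() if key != "signature"}
        for block in content
    ]


# Hypothetical block: the signature is a placeholder, not a real value.
turn = [{"type": "thinking", "thinking": "Check both orders.", "signature": "sig-a"}]
restored = load_turn(save_turn(turn))
shown = display_copy(turn)
```

If you store turns in a database, a column with no fixed length limit avoids truncating the signature.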

## Redacted thinking blocks

When part of the reasoning is redacted for safety, the API can return a `redacted_thinking` block, with encrypted data and no text.

(See `redacted_thinking_block` on `messages` in [the API reference](https://platform.claude.com/docs/en/api/messages#redacted_thinking_block).)

Send it back like any other thinking block. Code that keeps only blocks of type `thinking` drops `redacted_thinking` blocks with no warning, which breaks the turn. A redacted block isn’t the same as an empty `thinking` block from `display: "omitted"`.
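
The following sketch contrasts a filter that loses redacted blocks with one that matches both types. The encrypted payload is in the `data` field. The `is_thinking_block` helper, the tool name, and all values are hypothetical.

```python
from typing import Any

THINKING_TYPES = frozenset({"thinking", "redacted_thinking"})


def is_thinking_block(block: dict[str, Any]) -> bool:
    """Hypothetical helper: match both kinds of thinking block."""
    return block["type"] in THINKING_TYPES


# Hypothetical content.
content = [
    {"type": "thinking", "thinking": "Look up the order.", "signature": "sig-a"},
    {"type": "redacted_thinking", "data": "opaque-placeholder"},
    {"type": "tool_use", "id": "tool-1", "name": "get_order", "input": {}},
]

# Wrong: matches only `thinking`, so the redacted block is lost.
too_narrow = [block for block in content if block["type"] == "thinking"]

# Right: matches both types, in their original order.
all_thinking = [block for block in content if is_thinking_block(block)]
```

When you send a turn back, skipping the filter and passing the whole list is simpler than either version.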

## Send thinking blocks back

Add the response’s `content` to `messages` as one assistant message, unchanged.
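
For a tool loop, that step might look like the following sketch. It assumes plain dictionaries for blocks and string tool outputs. The `add_tool_round` helper, the tool name, and the IDs are hypothetical.

```python
import copy
from typing import Any

Block = dict[str, Any]
Message = dict[str, Any]


def add_tool_round(
    messages: list[Message], content: list[Block], outputs: dict[str, str]
) -> list[Message]:
    """Hypothetical helper: append the assistant turn, then its tool results."""
    # Copy the whole list: no filtering, editing, or reordering.
    assistant = {"role": "assistant", "content": copy.deepcopy(content)}
    # Answer each tool call by its ID. `outputs` maps tool call IDs to results.
    results = [
        {"type": "tool_result", "tool_use_id": block["id"], "content": outputs[block["id"]]}
        for block in content
        if block["type"] == "tool_use"
    ]
    return messages + [assistant, {"role": "user", "content": results}]


# Hypothetical conversation and response content.
history = [{"role": "user", "content": "What is the total for order 7?"}]
response_content = [
    {"type": "thinking", "thinking": "", "signature": "sig-a"},
    {"type": "tool_use", "id": "tool-1", "name": "get_order", "input": {"id": 7}},
]
next_messages = add_tool_round(history, response_content, {"tool-1": "10.00"})
```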

| Case | Rule |
| ----- | ----- |
| Returning tool results | Required. Send every thinking block of the turn in progress. |
| A later user turn | Recommended. The API keeps or strips blocks by model and bills only the ones that it keeps. |
| Leaving out earlier turns’ thinking | Allowed outside a tool loop, unless the block sits between two blocks that you keep |
| Editing, reordering, or dropping part of a run of consecutive thinking blocks | 400 error |
| Text added to an empty thinking block | Ignored |
| An assistant message with no thinking block | Valid with adaptive thinking, including history from a model or setting that didn’t think |
| A thinking block in a `user` message | 400 error |
| `cache_control` on a thinking block | 400 error |
| A request that ends with a thinking block | 400 error |
| A block that `max_tokens` cut off, with a `user` message after it | Accepted |
| Blocks from another model | Send them. The API drops the ones that the model can’t read, with no charge. Stripping them yourself also loses a [fallback credit](https://platform.claude.com/docs/en/build-with-claude/fallback-credit). |
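
Three of the 400 cases in this table are visible in the request itself, so a client can catch them before it sends anything. This is a minimal sketch of such a check, not the API’s own validation. The `find_thinking_errors` helper is hypothetical.

```python
from typing import Any


def find_thinking_errors(messages: list[dict[str, Any]]) -> list[str]:
    """Hypothetical pre-send check for three of the 400 cases."""
    errors: list[str] = []
    for index, message in enumerate(messages):
        content = message["content"]
        if isinstance(content, str):
            continue  # String content holds no blocks.
        for block in content:
            if block["type"] != "thinking":
                continue
            if message["role"] == "user":
                errors.append(f"message {index}: thinking block in a user message")
            if "cache_control" in block:
                errors.append(f"message {index}: cache_control on a thinking block")

    # The last block of the last message must not be a thinking block.
    last = messages[-1]["content"] if messages else ""
    if not isinstance(last, str) and last and last[-1]["type"] == "thinking":
        errors.append("request ends with a thinking block")
    return errors


# Hypothetical request that stops on a thinking block.
bad_request = [
    {"role": "user", "content": "Hi"},
    {
        "role": "assistant",
        "content": [{"type": "thinking", "thinking": "", "signature": "sig-a"}],
    },
]
problems = find_thinking_errors(bad_request)
```

The check can’t detect edited, reordered, or dropped blocks, because that needs the original response to compare against.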

On models with [preserved thinking](https://platform.claude.com/docs/en/build-with-claude/preserved-thinking), a block is also tied to the system prompt, tools, and messages before it. [Prefix checks on thinking blocks](https://platform.claude.com/docs/en/build-with-claude/preserved-thinking/prefix-checks#what-counts-as-an-edit) says what counts as a change, and [Which model switches keep the reasoning](https://platform.claude.com/docs/en/build-with-claude/preserved-thinking#which-model-switches-keep-reasoning) lists which models read each other’s blocks.

## Streaming

A thinking block opens with an empty `thinking` string, streams `thinking_delta` events, sends one `signature_delta`, and closes. A `redacted_thinking` block arrives whole in `content_block_start`, and an [estimated token count](https://platform.claude.com/docs/en/build-with-claude/thinking/reference/blocks#showing-progress) can follow it. [Event types](https://platform.claude.com/docs/en/build-with-claude/streaming#event-types) has the order of all events.

(See `thinking_delta` on `messages` in [the API reference](https://platform.claude.com/docs/en/api/messages#thinking_delta).)

(See `signature_delta` on `messages` in [the API reference](https://platform.claude.com/docs/en/api/messages#signature_delta).)

| `display` | `thinking_delta` events carry |
| ----- | ----- |
| `"summarized"` | The summary text, which on some models [arrives after the reasoning ends](https://platform.claude.com/docs/en/build-with-claude/thinking/reference/blocks#summaries-that-dont-stream) |
| `"omitted"` | An empty string, in at least one event |
| `"updates"` | Text in progress update blocks, and an empty string in reasoning blocks |
| `"titles"` | One [thinking title](https://platform.claude.com/docs/en/build-with-claude/thinking/titles) in each event that has text |
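
The table suggests two ways to handle the text: keep each title as its own item, and join all other text by block. The following sketch assumes that events are already parsed into dictionaries. The `visible_thinking` and `delta` helpers and the sample text are hypothetical.

```python
from typing import Any, Iterable


def visible_thinking(display: str, events: Iterable[dict[str, Any]]) -> list[str]:
    """Hypothetical helper: collect the thinking text to show a user."""
    titles: list[str] = []
    by_block: dict[int, str] = {}
    for event in events:
        payload = event.get("delta", {})
        if payload.get("type") != "thinking_delta" or not payload["thinking"]:
            continue  # Skip other events and empty strings.
        if display == "titles":
            titles.append(payload["thinking"])  # One whole title per event.
        else:
            index = event["index"]
            by_block[index] = by_block.get(index, "") + payload["thinking"]
    if display == "titles":
        return titles
    return [by_block[index] for index in sorted(by_block)]


def delta(index: int, text: str) -> dict[str, Any]:
    """Hypothetical helper: build a sample thinking_delta event."""
    return {
        "type": "content_block_delta",
        "index": index,
        "delta": {"type": "thinking_delta", "thinking": text},
    }


summary = visible_thinking("summarized", [delta(0, "Compare "), delta(0, "orders.")])
titles = visible_thinking("titles", [delta(0, "Reading"), delta(0, ""), delta(0, "Adding")])
```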

```sse Stream with display summarized wrap
event: content_block_start
data: {"type":"content_block_start","index":0,"content_block":{"type":"thinking","thinking":"","signature":""}}

event: content_block_delta
data: {"type":"content_block_delta","index":0,"delta":{"type":"thinking_delta","thinking":"Compare both orders, then add tax."}}

event: content_block_delta
data: {"type":"content_block_delta","index":0,"delta":{"type":"signature_delta","signature":"EqQBCgIYAhIM1gbcDa9GJwZA2b..."}}

event: content_block_stop
data: {"type":"content_block_stop","index":0}

event: content_block_start
data: {"type":"content_block_start","index":1,"content_block":{"type":"text","text":""}}
```

* Build the final message with the SDK’s helper, so that each block keeps its signature. [Get the final message without handling events](https://platform.claude.com/docs/en/build-with-claude/streaming#get-the-final-message-without-handling-events) names the helper for each language.
* Thinking text can arrive in large chunks between smaller ones, because the stream processes content in batches.
* An empty `thinking_delta` can arrive in a block that also carries text, so it doesn’t mean that the block is empty.
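
If you can’t use the SDK’s helper, the following sketch shows one way to rebuild blocks from the raw stream without losing the signature. It assumes that each event has a single `data:` line, and it handles only thinking, redacted thinking, and text blocks. The `build_blocks` helper and the sample stream are hypothetical.

```python
import json
from typing import Any


def build_blocks(sse_text: str) -> list[dict[str, Any]]:
    """Hypothetical helper: rebuild content blocks from raw SSE text."""
    blocks: dict[int, dict[str, Any]] = {}
    for line in sse_text.splitlines():
        # Assumption: one `data:` line per event.
        if not line.startswith("data:"):
            continue
        event = json.loads(line[len("data:"):])
        if event["type"] == "content_block_start":
            # A redacted block is already complete at this point.
            blocks[event["index"]] = dict(event["content_block"])
        elif event["type"] == "content_block_delta":
            block, delta = blocks[event["index"]], event["delta"]
            if delta["type"] == "thinking_delta":
                # Redacted blocks have no text field to append to.
                if block["type"] == "thinking":
                    block["thinking"] += delta["thinking"]
            elif delta["type"] == "signature_delta":
                block["signature"] = delta["signature"]
            elif delta["type"] == "text_delta":
                block["text"] += delta["text"]
    return [blocks[index] for index in sorted(blocks)]


# Hypothetical stream with an empty delta ahead of the text.
stream = """\
event: content_block_start
data: {"type":"content_block_start","index":0,"content_block":{"type":"thinking","thinking":"","signature":""}}

event: content_block_delta
data: {"type":"content_block_delta","index":0,"delta":{"type":"thinking_delta","thinking":""}}

event: content_block_delta
data: {"type":"content_block_delta","index":0,"delta":{"type":"thinking_delta","thinking":"Add tax."}}

event: content_block_delta
data: {"type":"content_block_delta","index":0,"delta":{"type":"signature_delta","signature":"sig-a"}}

event: content_block_stop
data: {"type":"content_block_stop","index":0}
"""
rebuilt = build_blocks(stream)
```

A complete client also has to assemble tool inputs and handle error events, which is why the SDK’s helper is the safer default.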

## Summaries that don’t stream

On Claude Opus 5.6 and Claude Sonnet 5.6, each `thinking` block’s summary arrives after the reasoning in that block ends. No request setting makes it stream while Claude thinks.

If you stream with `display: "summarized"`, expect a pause with no text, then the summary in `thinking_delta` events. The rest of the response streams as usual, including [progress updates](https://platform.claude.com/docs/en/build-with-claude/thinking/progress-updates).

### Show progress while Claude thinks

To show what Claude is working on, request [thinking titles](https://platform.claude.com/docs/en/build-with-claude/thinking/titles) in place of summaries.

To show how much Claude has thought so far, stream an estimated token count (in beta). Send the `thinking-token-count-2026-05-13` beta header ([how to send it on cloud platforms](https://platform.claude.com/docs/en/api/beta-headers#beta-features-on-other-platforms)). It adds an `estimated_tokens` field to `thinking_delta` events:

```sse Output wrap
event: content_block_delta
data: {"type":"content_block_delta","index":0,"delta":{"type":"thinking_delta","thinking":"","estimated_tokens":150}}
```

Each value is the approximate number of reasoning tokens since the last estimate, or `null` if the event has no estimate. Add the values for a running total. For billed tokens, read `usage` instead. If you build blocks from the stream yourself, expect these events in `redacted_thinking` blocks too. Those blocks have no text field to append to.

Estimates arrive at irregular intervals, so a pause doesn’t mean that the response has stalled. On Claude Opus 5.6 and Claude Sonnet 5.6, you get them with any `display` value. On other models, you get them with any value except `"summarized"`.
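
A progress counter can be sketched as a running sum that skips events with no estimate. The example assumes that events are parsed into dictionaries, so JSON `null` becomes `None`. The `running_totals` helper and the sample numbers are hypothetical.

```python
from typing import Any, Iterable, Iterator


def running_totals(events: Iterable[dict[str, Any]]) -> Iterator[int]:
    """Hypothetical helper: yield the estimated total after each new estimate."""
    total = 0
    for event in events:
        delta = event.get("delta", {})
        if delta.get("type") != "thinking_delta":
            continue
        estimate = delta.get("estimated_tokens")
        if estimate is None:
            continue  # The value is null, or the field is absent.
        total += estimate  # Each value counts tokens since the last estimate.
        yield total


# Hypothetical events with made-up estimates.
events = [
    {
        "type": "content_block_delta",
        "index": 0,
        "delta": {"type": "thinking_delta", "thinking": "", "estimated_tokens": value},
    }
    for value in (150, None, 90)
]
totals = list(running_totals(events))  # [150, 240]
```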

### Avoid timeouts while Claude thinks

While Claude thinks, the API keeps the stream open with events that carry no text, such as empty `thinking_delta` events. If your client or proxy times out while it waits for text, reset its timer on every event or raise its timeout.
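
One way to reset the timer on every event is to apply the timeout to each read instead of to the whole response. This is a minimal sketch, assuming that your client exposes the stream as an async iterator. The `with_idle_timeout`, `fake_stream`, and `collect` helpers and the time values are hypothetical.

```python
import asyncio
from typing import AsyncIterator, TypeVar

T = TypeVar("T")


async def with_idle_timeout(events: AsyncIterator[T], seconds: float) -> AsyncIterator[T]:
    """Hypothetical helper: time out only when no event arrives for `seconds`."""
    while True:
        try:
            # The limit starts over for each event, whether or not it has text.
            event = await asyncio.wait_for(events.__anext__(), seconds)
        except StopAsyncIteration:
            return
        yield event


async def fake_stream(count: int, gap: float) -> AsyncIterator[str]:
    """Hypothetical stand-in for a stream: empty events, then some text."""
    for _ in range(count):
        await asyncio.sleep(gap)
        yield ""
    yield "Done."


async def collect(count: int, gap: float, seconds: float) -> str:
    """Join the text of all events, or raise asyncio.TimeoutError on a stall."""
    stream = with_idle_timeout(fake_stream(count, gap), seconds)
    return "".join([text async for text in stream])


if __name__ == "__main__":
    # The text takes about 0.5 s, but no gap between events reaches 0.3 s.
    print(asyncio.run(collect(count=10, gap=0.05, seconds=0.3)))
```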

If you use the LiteLLM gateway, its OpenAI-format routes, such as `/chat/completions`, drop the empty events. Long thinking can then cause a timeout, even if you never show summaries. To avoid it, do one of the following:

* Raise your client’s timeout.
* Use LiteLLM’s `/v1/messages` route.
* On a LiteLLM proxy, set `sse_keepalive_ping_interval_seconds` to `15` under `litellm_settings` in its configuration file.
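
For the proxy option, the setting might look like the following fragment, assuming a YAML configuration file. The rest of the file is left out.

```yaml
# Assumption: a YAML proxy configuration. Other settings are omitted.
litellm_settings:
  sse_keepalive_ping_interval_seconds: 15
```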

### Handle a missing summary

A [summary that doesn’t stream](https://platform.claude.com/docs/en/build-with-claude/thinking/reference/blocks#summaries-that-dont-stream) arrives after the reasoning ends. If a refusal, an error, or a limit such as `max_tokens` cuts the reasoning off, the block has no summary. That’s true for both streaming and non-streaming requests. To handle those cases, see [Stop reasons and fallback](https://platform.claude.com/docs/en/build-with-claude/handling-stop-reasons) and [Error events](https://platform.claude.com/docs/en/build-with-claude/streaming#error-events).

A summary can also be missing from a response that ends normally, so always allow for an empty `thinking` field. If the block has a signature, [send it back](https://platform.claude.com/docs/en/build-with-claude/thinking/reference/blocks#send-thinking-blocks-back) as usual.
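
A display layer could fall back to a placeholder whenever the field is empty, as in this sketch. It assumes that you pass in the response’s `stop_reason` and covers only two cut-off values. The `summary_label` helper and the placeholder wording are hypothetical.

```python
from typing import Any, Optional

# Assumption: only these two stop reasons are treated as cut-offs here.
CUT_OFF_REASONS = frozenset({"max_tokens", "refusal"})


def summary_label(block: dict[str, Any], stop_reason: Optional[str]) -> str:
    """Hypothetical helper: pick display text without changing the block."""
    if block["thinking"]:
        return block["thinking"]
    if stop_reason in CUT_OFF_REASONS:
        return f"No summary (stopped: {stop_reason})"
    # A response that ends normally can also have no summary.
    return "No summary"


# Hypothetical block with a signature and no summary.
empty_block = {"type": "thinking", "thinking": "", "signature": "sig-a"}
label = summary_label(empty_block, "max_tokens")
```

The placeholder stays out of the block, so the block that you send back is unchanged.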

## More on thinking

<CardGroup cols={2}>
  <Card title="Thinking" icon="brain" href="https://platform.claude.com/docs/en/build-with-claude/thinking">
    Let Claude reason through a problem before it answers, and choose how much of that reasoning you see.
  </Card>

  <Card title="Pricing" icon="coins" href="https://platform.claude.com/docs/en/build-with-claude/thinking/pricing">
    How thinking tokens are billed, where the response reports them, and how to limit what thinking costs.
  </Card>

  <Card title="Troubleshooting" icon="tool" href="https://platform.claude.com/docs/en/build-with-claude/thinking-troubleshooting">
    Fix empty or missing thinking blocks, cut-off answers, lost cache hits, and errors about thinking blocks.
  </Card>

  <Card title="FAQ" icon="help" href="https://platform.claude.com/docs/en/build-with-claude/thinking/faq">
    Short answers about what thinking shows, what it costs, and what to store and send back.
  </Card>
</CardGroup>

## More reference

<CardGroup cols={2}>
  <Card title="Thinking configuration" icon="file" href="https://platform.claude.com/docs/en/build-with-claude/thinking/reference/configuration">
    The `thinking` field, what each model does with each value, display defaults, and the limits that apply with thinking.
  </Card>

  <Card title="Thinking with tool use" icon="file" href="https://platform.claude.com/docs/en/build-with-claude/thinking/reference/tool-use">
    How thinking works in a tool loop, with the blocks to send back, changes during a turn, tool choice, and where thinking appears.
  </Card>

  <Card title="Thinking context and caching" icon="file" href="https://platform.claude.com/docs/en/build-with-claude/thinking/reference/context-and-caching">
    Which earlier thinking blocks each model keeps, how thinking counts against the context window, and what invalidates the prompt cache.
  </Card>
</CardGroup>

## Examples

<CardGroup cols={2}>
  <Card title="Streaming thinking summaries" icon="lightbulb" href="https://platform.claude.com/docs/en/build-with-claude/thinking/examples/streaming-thinking-summaries">
    Show a summary of Claude’s thinking as it arrives, and then the answer.
  </Card>

  <Card title="Build an agent that thinks across tool calls" icon="graduation-cap" href="https://platform.claude.com/docs/en/build-with-claude/thinking/examples/think-with-tools-across-turns">
    Build a small inventory agent that reasons between tool calls and keeps its reasoning from one turn to the next.
  </Card>
</CardGroup>