---
title: Thinking configuration
url: https://platform.claude.com/docs/en/build-with-claude/thinking/reference/configuration
description: The thinking field, what each model does with each value, display defaults, and the limits that apply with thinking.
featureMetadata:
  status: stable
  zdr:
    eligibility: eligible
    note: Restrictions apply to [Covered Models](https://platform.claude.com/docs/en/manage-claude/api-and-data-retention#model-specific-data-retention-requirements).
  supportedModels:
    - claude-fable-5-2
    - claude-mythos-5-2
    - claude-fable-5-1
    - claude-mythos-5-1
    - claude-fable-5
    - claude-mythos-5
    - claude-mythos-preview
    - claude-opus-5-6
    - claude-opus-5-5
    - claude-opus-5
    - claude-sonnet-5-6
    - claude-sonnet-5-5
    - claude-sonnet-5
    - claude-haiku-5-5
    - claude-haiku-4-5-20251001
    - claude-opus-4-8
    - claude-opus-4-7
    - claude-opus-4-6
    - claude-sonnet-4-6
    - claude-opus-4-5-20251101
  supportedPlatforms:
    Claude API: stable
    Amazon Bedrock: stable
    Amazon Bedrock (bedrock-runtime): stable
    Claude Platform on AWS: stable
    Claude Models on Google Cloud (Anthropic managed): stable
    Claude Models on Google Cloud (Google managed): stable
    Microsoft Foundry: stable
---

## Request field

For the full schema, see `create.thinking` on `messages/create` in [the API reference](https://platform.claude.com/docs/en/api/messages/create#create.thinking).

| `type` | What it does | Other fields |
| ----- | ----- | ----- |
| `"adaptive"` | [Adaptive thinking](https://platform.claude.com/docs/en/build-with-claude/thinking/adaptive). Claude determines whether and how much to think. | `display`, `block_binding` |
| `"disabled"` | No thinking. See [Turn off thinking](https://platform.claude.com/docs/en/build-with-claude/thinking/turn-off). | None |
| `"between_tools"` | No up-front thinking. Progress updates come back with text. | None |
| `"enabled"` | [Extended thinking](https://platform.claude.com/docs/en/build-with-claude/extended-thinking), which is deprecated. Claude thinks against a token budget. | `budget_tokens` (required), `display`, `block_binding` |

`block_binding` is part of [preserved thinking](https://platform.claude.com/docs/en/build-with-claude/preserved-thinking) and needs the `thinking-binding-controls-2026-08-01` beta. [Prefix checks on thinking blocks](https://platform.claude.com/docs/en/build-with-claude/preserved-thinking/prefix-checks#preserved-thinking-controls) lists its values.
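
The field rules above can be checked before a request leaves your code. This is a minimal sketch: `build_thinking` is a hypothetical helper, not part of any SDK, and the budget of 4,000 tokens is an arbitrary example value. It covers only the beta that `block_binding` needs.

```python
# Fields that each type accepts besides "type", copied from the table above.
OTHER_FIELDS = {
    "adaptive": {"display", "block_binding"},
    "disabled": set(),
    "between_tools": set(),
    "enabled": {"budget_tokens", "display", "block_binding"},
}
BINDING_BETA = "thinking-binding-controls-2026-08-01"


def build_thinking(type_: str, **fields) -> tuple[dict, list[str]]:
    """Hypothetical helper: return a thinking object and the betas it needs."""
    extra = set(fields) - OTHER_FIELDS[type_]
    if extra:
        raise ValueError(f"{type_!r} does not take {sorted(extra)}")
    if type_ == "enabled" and "budget_tokens" not in fields:
        raise ValueError("'enabled' requires budget_tokens")
    # Only block_binding adds a beta in this sketch.
    betas = [BINDING_BETA] if "block_binding" in fields else []
    return {"type": type_, **fields}, betas


adaptive, adaptive_betas = build_thinking("adaptive", display="summarized")
extended, extended_betas = build_thinking("enabled", budget_tokens=4000)  # example budget
print(adaptive, adaptive_betas)
print(extended, extended_betas)
```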

## Thinking types by model

“At `high` or lower” means that the request works at `low`, `medium`, and `high` effort and returns a 400 error at `xhigh` or `max`.

| Model | No `thinking` field | `"adaptive"` | `"disabled"` | `"enabled"` |
| ----- | ----- | ----- | ----- | ----- |
| [Fable 5.2](https://platform.claude.com/docs/en/models/fable-5-2/overview) | Adaptive | Adaptive | 400 error | 400 error |
| [Mythos 5.2](https://platform.claude.com/docs/en/models/mythos-5-2/overview) | Adaptive | Adaptive | 400 error | 400 error |
| [Opus 5.6](https://platform.claude.com/docs/en/models/opus-5-6/overview) | Adaptive | Adaptive | 400 error | 400 error |
| [Sonnet 5.6](https://platform.claude.com/docs/en/models/sonnet-5-6/overview) | Adaptive | Adaptive | 400 error | 400 error |
| [Opus 5.5](https://platform.claude.com/docs/en/models/opus-5-5/overview) | Adaptive | Adaptive | 400 error | 400 error |
| [Sonnet 5.5](https://platform.claude.com/docs/en/models/sonnet-5-5/overview) | Adaptive | Adaptive | 400 error | 400 error |
| [Haiku 5.5](https://platform.claude.com/docs/en/models/haiku-5-5/overview) | Adaptive | Adaptive | Off, at `high` or lower | 400 error |
| [Fable 5.1](https://platform.claude.com/docs/en/models/fable-5-1/overview) | Adaptive | Adaptive | 400 error | 400 error |
| [Mythos 5.1](https://platform.claude.com/docs/en/models/mythos-5-1/overview) | Adaptive | Adaptive | 400 error | 400 error |
| [Fable 5](https://platform.claude.com/docs/en/models/fable-5/overview) | Adaptive | Adaptive | 400 error | 400 error |
| [Mythos 5](https://platform.claude.com/docs/en/models/mythos-5/overview) | Adaptive | Adaptive | 400 error | 400 error |
| Mythos Preview | Adaptive | Adaptive | 400 error | Extended |
| [Opus 5](https://platform.claude.com/docs/en/models/opus-5/overview) | Adaptive | Adaptive | Off, at `high` or lower | 400 error |
| [Sonnet 5](https://platform.claude.com/docs/en/models/sonnet-5/overview) | Adaptive | Adaptive | Off | 400 error |
| [Opus 4.8](https://platform.claude.com/docs/en/models/opus-4-8/overview) | Off | Adaptive | Off | 400 error |
| [Opus 4.7](https://platform.claude.com/docs/en/models/opus-4-7/overview) | Off | Adaptive | Off | 400 error |
| [Opus 4.6](https://platform.claude.com/docs/en/models/opus-4-6/overview) | Off | Adaptive | Off | Extended, deprecated |
| [Sonnet 4.6](https://platform.claude.com/docs/en/models/sonnet-4-6/overview) | Off | Adaptive | Off | Extended, deprecated |
| [Opus 4.5](https://platform.claude.com/docs/en/models/opus-4-5/overview) | Off | 400 error | Off | Extended |
| [Haiku 4.5](https://platform.claude.com/docs/en/models/haiku-4-5/overview) | Off | 400 error | Off | Extended |

Only Claude Sonnet 5.5 accepts `"between_tools"`, which turns off up-front thinking at `high` effort or lower. Every other model returns a 400 error for it.

Where a model accepts both `"adaptive"` and `"enabled"`, use `"adaptive"`. On a model that thinks by default, sending `{"type": "adaptive"}` is the same as leaving the field out, for behavior and for caching.
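
The outcome depends on the model, the type, and sometimes the effort level. The following sketch encodes a few rows of the table as a lookup. `outcome` is a hypothetical helper, and it assumes that the effort limit on `"between_tools"` works the same way as the one on `"disabled"`.

```python
from typing import Optional

ERROR = "400 error"
HIGH_OR_LOWER = {"low", "medium", "high"}

# A subset of the table. None stands for "no thinking field".
# A type that is missing from a row returns a 400 error.
ROWS = {
    "claude-opus-5-6": {None: "Adaptive", "adaptive": "Adaptive"},
    "claude-sonnet-5-5": {
        None: "Adaptive",
        "adaptive": "Adaptive",
        "between_tools": "No up-front thinking",
    },
    "claude-opus-5": {None: "Adaptive", "adaptive": "Adaptive", "disabled": "Off"},
    "claude-opus-4-6": {
        None: "Off",
        "adaptive": "Adaptive",
        "disabled": "Off",
        "enabled": "Extended, deprecated",
    },
    "claude-haiku-4-5-20251001": {None: "Off", "disabled": "Off", "enabled": "Extended"},
}

# Pairs that work only at high effort or lower.
# Assumption: the limit on between_tools also ends in a 400 error above high.
EFFORT_LIMITED = {
    ("claude-opus-5", "disabled"),
    ("claude-sonnet-5-5", "between_tools"),
}


def outcome(model: str, type_: Optional[str], effort: str) -> str:
    """Hypothetical helper: predict what a model does with a thinking type."""
    if (model, type_) in EFFORT_LIMITED and effort not in HIGH_OR_LOWER:
        return ERROR
    return ROWS[model].get(type_, ERROR)


print(outcome("claude-opus-5", "disabled", "high"))   # Off
print(outcome("claude-opus-5", "disabled", "xhigh"))  # 400 error
```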

To check a model in code, read [`capabilities.thinking.types`](https://platform.claude.com/docs/en/models/overview#using-the-models-api) from the Models API. Check each key independently of the others. A supported value can still be rejected for another reason, such as the effort level.
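
As a minimal sketch, the following code reads each key separately and prefers `"adaptive"` over `"enabled"`. It assumes that each entry under `types` has a Boolean `supported` key, so confirm the shape against a real response. The helpers and the sample record are hypothetical.

```python
from typing import Optional


def supported_types(model_info: dict) -> set[str]:
    """Hypothetical helper: collect the types whose own key reports support."""
    types = model_info.get("capabilities", {}).get("thinking", {}).get("types", {})
    # Assumption: each entry looks like {"supported": true} or {"supported": false}.
    return {name for name, entry in types.items() if entry.get("supported")}


def pick_type(model_info: dict) -> Optional[str]:
    """Hypothetical helper: use adaptive when available, then extended thinking."""
    supported = supported_types(model_info)
    for candidate in ("adaptive", "enabled"):
        if candidate in supported:
            return candidate
    return None


# Hypothetical record, not a real Models API response.
sample = {
    "capabilities": {
        "thinking": {
            "types": {"adaptive": {"supported": True}, "enabled": {"supported": True}}
        }
    }
}
print(pick_type(sample))  # adaptive
```

Keep handling 400 errors after this check, because the lookup doesn’t account for the rest of the request.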

## Display values

`display` sets which text the thinking blocks hold. It doesn’t change what Claude generates, what you’re billed, or the signature, and you can change it between requests.

| Value | Reasoning blocks | Progress update blocks | Beta header |
| ----- | ----- | ----- | ----- |
| `"summarized"` | Summary text | Summary text, with nothing that distinguishes it from reasoning | None |
| `"omitted"` | Empty | Empty | None |
| `"updates"` | Empty | Summary text | `thinking-display-updates-2026-08-18` |
| `"titles"` | Zero or more [thinking titles](https://platform.claude.com/docs/en/build-with-claude/thinking/titles), if you stream | At most one title | `thinking-display-titles-2026-12-01` |

* With `"omitted"`, a stream sends no thinking text, so the answer starts sooner.
* Sending `display` with `"disabled"` or `"between_tools"` returns a 400 error.
* When Claude skips thinking, the response has no thinking block, regardless of the `display` value.
* In Ruby, a plain hash takes `display:`, and the typed class spells it `display_`.
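
Two of the values need a beta header, and two types reject `display` entirely. This sketch pairs a value with its header, assuming that you send betas in the `anthropic-beta` HTTP header. `with_display` is a hypothetical helper.

```python
# Beta that each display value needs, or None.
DISPLAY_BETAS = {
    "summarized": None,
    "omitted": None,
    "updates": "thinking-display-updates-2026-08-18",
    "titles": "thinking-display-titles-2026-12-01",
}


def with_display(thinking: dict, display: str) -> tuple[dict, dict]:
    """Hypothetical helper: return the thinking object and any extra headers."""
    if thinking["type"] in ("disabled", "between_tools"):
        raise ValueError(f"display is rejected with {thinking['type']!r}")
    beta = DISPLAY_BETAS[display]
    # Assumption: the beta name goes in the anthropic-beta header.
    headers = {"anthropic-beta": beta} if beta else {}
    return {**thinking, "display": display}, headers


thinking, headers = with_display({"type": "adaptive"}, "updates")
print(thinking)
print(headers)
```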

## Display defaults by model

| Default | Models |
| ----- | ----- |
| `"omitted"` | Claude Fable 5.2, Claude Mythos 5.2, Claude Opus 5.6, Claude Sonnet 5.6, Claude Opus 5.5, Claude Sonnet 5.5, Claude Haiku 5.5, Claude Fable 5.1, Claude Mythos 5.1, Claude Fable 5, Claude Mythos 5, Claude Mythos Preview, Claude Opus 5, Claude Sonnet 5, Claude Opus 4.8, Claude Opus 4.7 |
| `"summarized"` | Claude Opus 4.6, Claude Sonnet 4.6, Claude Opus 4.5, Claude Haiku 4.5 |
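
The same `thinking` object can return text on one model and empty blocks on another. The following sketch shows which value applies. `effective_display` is a hypothetical helper, and it assumes that the model is one of those in the table.

```python
# Models whose default is "summarized". The rest of the table defaults to "omitted".
SUMMARIZED_BY_DEFAULT = {
    "claude-opus-4-6",
    "claude-sonnet-4-6",
    "claude-opus-4-5-20251101",
    "claude-haiku-4-5-20251001",
}


def effective_display(model: str, thinking: dict) -> str:
    """Hypothetical helper: an explicit display wins over the model default."""
    # Assumption: model appears in the defaults table.
    default = "summarized" if model in SUMMARIZED_BY_DEFAULT else "omitted"
    return thinking.get("display", default)


print(effective_display("claude-opus-4-6", {"type": "adaptive"}))  # summarized
print(effective_display("claude-opus-4-7", {"type": "adaptive"}))  # omitted
```

If your application shows thinking text, setting `display` explicitly keeps the behavior the same when you change models.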

## Thinking and effort

`thinking` sets whether Claude thinks in thinking blocks. [Effort](https://platform.claude.com/docs/en/build-with-claude/effort), at `output_config.effort`, sets how much work goes into the whole response.

| Goal | Change |
| ----- | ----- |
| Lower cost or latency | Lower effort. It scales down the whole response, thinking included. |
| More frequent or deeper thinking | Raise effort, then [steer thinking from the prompt](https://platform.claude.com/docs/en/build-with-claude/thinking/adaptive#steer-thinking-from-the-prompt). |
| No thinking text in responses | Set `display` to `"omitted"`. |
| A hard limit on output | Set `max_tokens`. |
| A target for a whole agent loop | Set a [task budget](https://platform.claude.com/docs/en/build-with-claude/task-budgets). |
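
Each goal maps to a different part of the request body. This minimal sketch shows where effort, `display`, and `max_tokens` sit. `build_request` is a hypothetical helper, and the model, prompt, and token limit are example values.

```python
import json


def build_request(prompt: str, effort: str, show_thinking: bool, max_tokens: int) -> dict:
    """Hypothetical helper: place each control in a Messages request body."""
    return {
        "model": "claude-opus-5-5",  # example model
        "max_tokens": max_tokens,  # hard limit on output
        "thinking": {
            "type": "adaptive",
            # Changes the text you receive, not what Claude generates.
            "display": "summarized" if show_thinking else "omitted",
        },
        "output_config": {"effort": effort},  # scales the whole response
        "messages": [{"role": "user", "content": prompt}],
    }


# Lower cost and no thinking text, with an example limit of 4,096 tokens.
body = build_request("Is 1,001 prime?", effort="low", show_thinking=False, max_tokens=4096)
print(json.dumps(body, indent=2))
```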

## Output limit

`max_tokens` covers thinking and text together, and Claude doesn’t write past it. In a tool loop, each request has its own limit. A request with [server tools](https://platform.claude.com/docs/en/agents-and-tools/tool-use/server-tools) can call the model more than once, so its `usage.output_tokens` can be higher than `max_tokens`. The following table lists each model’s maximum and the higher ceiling that [extended output](https://platform.claude.com/docs/en/build-with-claude/batch-processing#extended-output-beta) allows in batches.

| Model | Max output tokens | Batches beta ceiling |
| :---- | :---- | :---- |
| Claude Fable 5.2 | 128K | — |
| Claude Mythos 5.2 | 128K | — |
| Claude Fable 5.1 | 128K | — |
| Claude Mythos 5.1 | 128K | — |
| Claude Fable 5 | 128K | — |
| Claude Mythos 5 | 128K | — |
| Claude Mythos Preview | 128K | Not available |
| Claude Opus 5.6 | 128K | Not available |
| Claude Opus 5.5 | 128K | 300K |
| Claude Opus 5 | 128K | 300K |
| Claude Opus 4.8 | 128K | 300K |
| Claude Opus 4.7 | 128K | 300K |
| Claude Opus 4.6 | 128K | 300K |
| Claude Opus 4.5 | 64K | Not available |
| Claude Sonnet 5.6 | 128K | Not available |
| Claude Sonnet 5.5 | 128K | 300K |
| Claude Sonnet 5 | 128K | 300K |
| Claude Sonnet 4.6 | 128K | 300K |
| Claude Haiku 5.5 | 128K | 300K |
| Claude Haiku 4.5 | 64K | Not available |
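
Because thinking and text share one limit, the tokens that Claude spends on thinking reduce the room for the answer. The following sketch uses three rows of the table and assumes that K means 1,000 tokens. Both helpers and the token counts in the example are hypothetical.

```python
# (max output tokens, batches beta ceiling or None). Assumption: K means 1,000.
LIMITS = {
    "claude-opus-5-6": (128_000, None),
    "claude-opus-5-5": (128_000, 300_000),
    "claude-haiku-4-5-20251001": (64_000, None),
}


def clamp_max_tokens(model: str, requested: int, extended_batch: bool = False) -> int:
    """Hypothetical helper: cap max_tokens at the limit that applies."""
    standard, ceiling = LIMITS[model]
    limit = ceiling if extended_batch and ceiling is not None else standard
    return min(requested, limit)


def room_for_text(max_tokens: int, thinking_tokens: int) -> int:
    """Hypothetical helper: tokens left for text in one model call."""
    return max(0, max_tokens - thinking_tokens)


print(clamp_max_tokens("claude-opus-5-5", 200_000))                       # 128000
print(clamp_max_tokens("claude-opus-5-5", 200_000, extended_batch=True))  # 200000
print(room_for_text(16_000, 12_000))                                      # 4000
```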

With [Resumable Messages](https://platform.claude.com/docs/en/build-with-claude/resumption) turned on, an unfinished `thinking` block is left out of `content`, has no signature, and can’t be sent back. Only the resumption token can continue it.

## Long requests

Expect longer response times when Claude thinks. A request with more than about 32,000 tokens of thinking can hit timeouts and connection limits, so use [batch processing](https://platform.claude.com/docs/en/build-with-claude/batch-processing) for it. Some SDKs also refuse a non-streaming request with a large `max_tokens` value, although the API has no such rule. The following table lists the threshold for each SDK, and [Long requests](https://platform.claude.com/docs/en/api/errors#long-requests) shows how to get one complete message from a stream.

| SDK | Refuses when | Raises |
| ----- | ----- | ----- |
| Python | `max_tokens` is over 21,333 | `ValueError` |
| TypeScript | `max_tokens` is over 21,333 | `AnthropicError` |
| Go | `MaxTokens` is over 21,333 | An error |
| Ruby | `max_tokens` is over 21,333 | `ArgumentError` |
| Rust | `max_tokens` is over 21,333 | An error |
| C#, Java, PHP, and the CLI | Never, for the models in [Claude models](https://platform.claude.com/docs/en/models/overview) | Nothing. The request runs until it times out. |
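
The two thresholds suggest a simple way to choose how to send a request. This is a minimal sketch for an SDK that enforces the 21,333 threshold. `choose_delivery` is a hypothetical helper, and it assumes that you can estimate the thinking tokens in advance.

```python
SDK_NON_STREAMING_LIMIT = 21_333  # largest max_tokens these SDKs send without streaming
LONG_THINKING = 32_000  # approximate point where timeouts can start


def choose_delivery(max_tokens: int, expected_thinking_tokens: int) -> str:
    """Hypothetical helper. Assumption: the caller estimates the thinking tokens."""
    if expected_thinking_tokens > LONG_THINKING:
        return "batch"
    if max_tokens > SDK_NON_STREAMING_LIMIT:
        return "stream"
    return "non-streaming"


print(choose_delivery(21_333, 8_000))   # non-streaming
print(choose_delivery(21_334, 8_000))   # stream
print(choose_delivery(64_000, 40_000))  # batch
```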

## Sampling parameters

| API version | Models | `temperature` | `top_p` | `top_k` |
| ----- | ----- | ----- | ----- | ----- |
| `2026-10-21` | All | Not accepted | Not accepted | Not accepted |
| `2023-06-01` | Claude 4.7 and later models, Claude Mythos Preview | Only 1 | Only 0.99 | Not accepted |
| `2023-06-01` | Claude Opus 4.6, Claude Sonnet 4.6, Claude Opus 4.5, Claude Haiku 4.5, with thinking | Only 1 | 0.95–1 | Not accepted |
| `2023-06-01` | The same four models, without thinking | 0–1 | 0–1 | 0 or more |

Any other value returns a 400 error. On Claude 4.7 and later models, a `top_p` of 1 returns the error, although the field’s description allows 0.99 or more.

A request that has both `temperature` and `top_p` returns a 400 error on every model in the table, even at the defaults. Where `top_k` is accepted, you can combine it with either one.
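
The sampling rules can be sketched as one range check for each row of the table. `sampling_errors` and its flags are hypothetical: `newer_model` stands for Claude 4.7 and later models or Claude Mythos Preview, and the messages are not the API’s own error text.

```python
import math

SAMPLING_KEYS = ("temperature", "top_p", "top_k")


def sampling_errors(api_version: str, newer_model: bool, thinking: bool, body: dict) -> list[str]:
    """Hypothetical helper: list the sampling problems in a request body."""
    # Inclusive (low, high) ranges. A key that is missing is not accepted.
    if api_version == "2026-10-21":
        ranges = {}
    elif newer_model:
        ranges = {"temperature": (1, 1), "top_p": (0.99, 0.99)}
    elif thinking:
        ranges = {"temperature": (1, 1), "top_p": (0.95, 1)}
    else:
        ranges = {"temperature": (0, 1), "top_p": (0, 1), "top_k": (0, math.inf)}

    errors = []
    for key in SAMPLING_KEYS:
        if key not in body:
            continue
        if key not in ranges:
            errors.append(f"{key} is not accepted")
        elif not ranges[key][0] <= body[key] <= ranges[key][1]:
            errors.append(f"{key} is out of range")
    if "temperature" in body and "top_p" in body:
        errors.append("temperature and top_p can't be combined")
    return errors


print(sampling_errors("2023-06-01", True, True, {"top_p": 1}))  # ['top_p is out of range']
print(sampling_errors("2023-06-01", False, False, {"top_p": 0.5, "top_k": 40}))  # []
```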

## Other request fields

| Field | With thinking |
| ----- | ----- |
| `temperature`, `top_p`, `top_k` | Not accepted in API version `2026-10-21`. For earlier versions, see [Sampling parameters](https://platform.claude.com/docs/en/build-with-claude/thinking/reference/configuration#sampling-parameters). |
| A final `assistant` message | Claude 4.6 and later models and Claude Mythos Preview reject [prefill](https://platform.claude.com/docs/en/build-with-claude/working-with-messages#putting-words-in-claudes-mouth). On other models, the API serves a prefilled request with thinking off. |
| `stop_sequences` | Matched only outside thinking. A sequence that Claude writes while it thinks doesn’t end the response. |
| `tool_choice` | See [Tool choice](https://platform.claude.com/docs/en/build-with-claude/thinking/reference/tool-use#tool-choice) in Thinking with tool use. |
| `output_config.format` | Supported. The text block holds only the JSON, so Claude works out the answer in its thinking. |
| `context_management` | [Thinking block clearing](https://platform.claude.com/docs/en/build-with-claude/context-editing#thinking-block-clearing) returns a 400 error when thinking is off. |
| `compaction`, or a `compact_20260112` edit | The summary call uses the request’s `thinking`, within `max_tokens`. See [Compaction on demand](https://platform.claude.com/docs/en/build-with-claude/compaction-on-demand) and [Compaction at a token threshold](https://platform.claude.com/docs/en/build-with-claude/compaction-threshold). |
| The advisor tool in `tools` | `thinking` applies to the executor only. See [Advisor tool](https://platform.claude.com/docs/en/agents-and-tools/tool-use/advisor-tool). |
| `thread` | `thinking` is fixed for a [message thread](https://platform.claude.com/docs/en/build-with-claude/message-threads#what-to-send), apart from `display` and `block_binding`. |
| `fallbacks` | See [Server-side fallback requests](https://platform.claude.com/docs/en/build-with-claude/refusals-and-fallback/server-side-fallback/requests) for the type that each fallback model uses. |
| `cache_control` | See [Prompt caching](https://platform.claude.com/docs/en/build-with-claude/thinking/reference/context-and-caching#prompt-caching) in Thinking context and caching. |
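
The prefill and `thread` rows are easy to check in your own code. The following is a minimal sketch with two hypothetical helpers. The `rejects_prefill` flag is an assumption that you set for Claude 4.6 and later models and Claude Mythos Preview.

```python
# The only thinking fields that can change within a message thread.
THREAD_MUTABLE = {"display", "block_binding"}


def thread_change_allowed(first: dict, later: dict) -> bool:
    """Hypothetical helper: compare thinking objects, ignoring the mutable fields."""
    def fixed(thinking: dict) -> dict:
        return {k: v for k, v in thinking.items() if k not in THREAD_MUTABLE}

    return fixed(first) == fixed(later)


def prefill_outcome(messages: list[dict], rejects_prefill: bool) -> str:
    """Hypothetical helper. Assumption: the caller sets rejects_prefill by model."""
    if not messages or messages[-1]["role"] != "assistant":
        return "no prefill"
    return "rejected" if rejects_prefill else "served with thinking off"


print(thread_change_allowed({"type": "adaptive"}, {"type": "adaptive", "display": "omitted"}))  # True
print(thread_change_allowed({"type": "adaptive"}, {"type": "disabled"}))  # False

prefilled = [{"role": "user", "content": "Hi"}, {"role": "assistant", "content": "{"}]
print(prefill_outcome(prefilled, rejects_prefill=True))  # rejected
```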

## Other endpoints

* **OpenAI SDK compatibility:** `"adaptive"` returns a 400 error on this endpoint. [OpenAI SDK compatibility](https://platform.claude.com/docs/en/cli-sdks-libraries/libraries/openai-sdk#thinking-support) lists the values that work.

## Managed Agents

Managed Agents sets the thinking configuration for you, so an agent has no `thinking` field. The configuration is adaptive thinking, except on Claude 4.5 models, which use extended thinking with a fixed budget that you can’t change. A session’s `agent.thinking` event signals progress and carries no thinking text.

## More on thinking

<CardGroup cols={2}>
  <Card title="Thinking" icon="brain" href="https://platform.claude.com/docs/en/build-with-claude/thinking">
    Let Claude reason through a problem before it answers, and choose how much of that reasoning you see.
  </Card>

  <Card title="Pricing" icon="coins" href="https://platform.claude.com/docs/en/build-with-claude/thinking/pricing">
    How thinking tokens are billed, where the response reports them, and how to limit what thinking costs.
  </Card>

  <Card title="Troubleshooting" icon="tool" href="https://platform.claude.com/docs/en/build-with-claude/thinking-troubleshooting">
    Fix empty or missing thinking blocks, cut-off answers, lost cache hits, and errors about thinking blocks.
  </Card>

  <Card title="FAQ" icon="help" href="https://platform.claude.com/docs/en/build-with-claude/thinking/faq">
    Short answers about what thinking shows, what it costs, and what to store and send back.
  </Card>
</CardGroup>

## More reference

<CardGroup cols={2}>
  <Card title="Thinking blocks" icon="file" href="https://platform.claude.com/docs/en/build-with-claude/thinking/reference/blocks">
    The thinking and redacted thinking blocks in a response, their summaries and signatures, how they stream, and how to send them back.
  </Card>

  <Card title="Thinking with tool use" icon="file" href="https://platform.claude.com/docs/en/build-with-claude/thinking/reference/tool-use">
    How thinking works in a tool loop, with the blocks to send back, changes during a turn, tool choice, and where thinking appears.
  </Card>

  <Card title="Thinking context and caching" icon="file" href="https://platform.claude.com/docs/en/build-with-claude/thinking/reference/context-and-caching">
    Which earlier thinking blocks each model keeps, how thinking counts against the context window, and what invalidates the prompt cache.
  </Card>
</CardGroup>

## Examples

<CardGroup cols={2}>
  <Card title="Streaming thinking summaries" icon="lightbulb" href="https://platform.claude.com/docs/en/build-with-claude/thinking/examples/streaming-thinking-summaries">
    Show a summary of Claude’s thinking as it arrives, and then the answer.
  </Card>

  <Card title="Build an agent that thinks across tool calls" icon="graduation-cap" href="https://platform.claude.com/docs/en/build-with-claude/thinking/examples/think-with-tools-across-turns">
    Build a small inventory agent that reasons between tool calls and keeps its reasoning from one turn to the next.
  </Card>
</CardGroup>