---
title: Thinking context and caching
url: https://platform.claude.com/docs/en/build-with-claude/thinking/reference/context-and-caching
description: Which earlier thinking blocks each model keeps, how thinking counts against the context window, and what invalidates the prompt cache.
featureMetadata:
  status: stable
  zdr:
    eligibility: eligible
    note: Restrictions apply to [Covered Models](https://platform.claude.com/docs/en/manage-claude/api-and-data-retention#model-specific-data-retention-requirements).
  supportedModels:
    - claude-fable-5-2
    - claude-mythos-5-2
    - claude-fable-5-1
    - claude-mythos-5-1
    - claude-fable-5
    - claude-mythos-5
    - claude-mythos-preview
    - claude-opus-5-6
    - claude-opus-5-5
    - claude-opus-5
    - claude-sonnet-5-6
    - claude-sonnet-5-5
    - claude-sonnet-5
    - claude-haiku-5-5
    - claude-haiku-4-5-20251001
    - claude-opus-4-8
    - claude-opus-4-7
    - claude-opus-4-6
    - claude-sonnet-4-6
    - claude-opus-4-5-20251101
  supportedPlatforms:
    Claude API: stable
    Amazon Bedrock: stable
    Amazon Bedrock (bedrock-runtime): stable
    Claude Platform on AWS: stable
    Claude Models on Google Cloud (Anthropic managed): stable
    Claude Models on Google Cloud (Google managed): stable
    Microsoft Foundry: stable
---

## Blocks kept by model

When you send thinking blocks back, the model you call determines which ones stay in the context. You don’t need to remove any yourself.

| Default | Models |
| ----- | ----- |
| Keeps thinking from all earlier turns | Claude Fable 5.2, Claude Mythos 5.2, Claude Opus 5.6, Claude Sonnet 5.6, Claude Opus 5.5, Claude Sonnet 5.5, Claude Haiku 5.5, Claude Fable 5.1, Claude Mythos 5.1, Claude Fable 5, Claude Mythos 5, Claude Mythos Preview, Claude Opus 5, Claude Sonnet 5, Claude Opus 4.8, Claude Opus 4.7, Claude Opus 4.6, Claude Sonnet 4.6, Claude Opus 4.5 |
| Keeps only the turn in progress | Claude Haiku 4.5 and, on platforms that still serve them, Claude Sonnet 4.5, Claude Opus 4.1, Claude Opus 4, and Claude Sonnet 4 |

* To change the default in either direction, use [thinking block clearing](https://platform.claude.com/docs/en/build-with-claude/context-editing#thinking-block-clearing). Clearing also applies to progress updates.
* Keeping blocks allows cache hits across a conversation and has no negative effect on model performance, but it uses more of the context window.
* A model that keeps only the turn in progress strips earlier blocks as soon as you send a user message that isn’t a tool result.
* Even with thinking off, blocks from earlier turns can stay in the context and be billed as input.
* A block can also be dropped after a model switch or an edit to the history. [Preserved thinking](https://platform.claude.com/docs/en/build-with-claude/preserved-thinking) has those rules.

## Context window

| Thinking from | Counts toward `max_tokens` | Uses the context window | Billed as |
| ----- | ----- | ----- | ----- |
| The current request | Yes | Yes | Output |
| Earlier requests of the turn in progress | No | Yes | Input |
| Earlier turns, on a model that keeps them | No | Yes | Input |
| Earlier turns, on a model that strips them | No | No | Not billed |
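The table can be sketched as a small accounting function. `ThinkingTokens`, `account`, and the token counts are hypothetical, and the sketch counts only thinking tokens, not the rest of the conversation.

```python
from dataclasses import dataclass


@dataclass
class ThinkingTokens:
    """Hypothetical grouping of thinking tokens by where they came from."""

    current_request: int
    earlier_in_turn: int
    earlier_turns: int


def account(tokens: ThinkingTokens, keeps_earlier_turns: bool) -> dict:
    """Apply the table's rows to one request."""
    # Thinking from the turn in progress always carries over as input.
    carried = tokens.earlier_in_turn
    # Thinking from finished turns carries over only if the model keeps it.
    if keeps_earlier_turns:
        carried += tokens.earlier_turns
    return {
        "max_tokens": tokens.current_request,
        "context_window": tokens.current_request + carried,
        "billed_input": carried,
        "billed_output": tokens.current_request,
    }


# Made-up counts for illustration.
tokens = ThinkingTokens(current_request=400, earlier_in_turn=900, earlier_turns=3000)
kept = account(tokens, keeps_earlier_turns=True)  # context_window: 4300
stripped = account(tokens, keeps_earlier_turns=False)  # context_window: 1300
```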

A kept block counts at the length of the full thinking, even when its `thinking` text is empty. For example, a first request on Claude Opus 5.5 had 64 input tokens and 505 output tokens, 163 of which were hidden thinking. The follow-up request had 583 input tokens.
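A quick check of those numbers shows what the follow-up total leaves over once the first exchange is counted in full.

```python
# Counts from the example above.
first_input = 64
first_output = 505
hidden_thinking = 163
follow_up_input = 583

# The first exchange, replayed with its hidden thinking counted in full.
replayed = first_input + first_output  # 569

# What the follow-up total leaves over.
remainder = follow_up_input - replayed  # 14

# For comparison, the replayed size if hidden thinking weren't counted.
replayed_without_thinking = replayed - hidden_thinking  # 406
```

A token estimate built only from the visible text would come in 163 tokens low for this exchange.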

If the input plus `max_tokens` is larger than the context window, the API still accepts the request. Generation that reaches the window limit stops with a `stop_reason` of `model_context_window_exceeded`. [Context window overflow behavior](https://platform.claude.com/docs/en/build-with-claude/context-windows#context-window-overflow-behavior) lists each overflow case, and [token counting](https://platform.claude.com/docs/en/build-with-claude/token-counting) measures a conversation before you send it.
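One way to plan for this is to estimate the room left for output before you send, and then check `stop_reason` afterward. In this sketch, `output_room` and `next_step` are hypothetical helpers, the 200,000-token window is a placeholder, and the suggested actions are only examples.

```python
def output_room(input_tokens: int, max_tokens: int, context_window: int) -> int:
    """Hypothetical helper: tokens left for thinking and text in this request."""
    # Output is capped by max_tokens or by the space left in the window.
    return max(0, min(max_tokens, context_window - input_tokens))


def next_step(stop_reason: str) -> str:
    """Hypothetical helper: suggest an action for a cut-off response."""
    if stop_reason == "model_context_window_exceeded":
        # The window ran out, so a larger max_tokens wouldn't help.
        return "shorten the history"
    if stop_reason == "max_tokens":
        # The output cap was reached before the window was.
        return "raise max_tokens"
    return "none"


# Placeholder sizes: the window leaves less room than max_tokens asks for.
room = output_room(input_tokens=190_000, max_tokens=16_000, context_window=200_000)
print(room)  # 10000
```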

## Prompt caching

The thinking settings and the effort level are part of the prompt, so changing them between requests can invalidate cached content.

| Change between requests | Cached tools and system prompt | Cached messages |
| ----- | ----- | ----- |
| None, or a setting passed explicitly at its default value | Kept | Kept |
| `display` | Kept | Kept |
| `thinking.type` or `budget_tokens` | Can miss, depending on the model | Miss |
| Top-level effort, on Claude Opus 5, Claude Sonnet 5, Claude Fable 5, Claude Mythos 5, and earlier models | Can miss | Can miss |
| Top-level effort, on other models | Kept | Can miss |
| [Per-message effort](https://platform.claude.com/docs/en/build-with-claude/effort-per-message), appended | Kept | Kept |
| Guidance added to the latest user message | Kept | Kept |
| A thinking block that’s dropped or cleared | Kept | Miss from that block on |

Plan as if any change to the thinking type, the budget, or the top-level effort invalidates the whole cache.
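That planning rule can be sketched as a comparison of two request bodies. `may_invalidate_cache` is a hypothetical helper. `display` sits inside `thinking`, and top-level effort sits at `output_config.effort`. The setting values are placeholders.

```python
def cache_settings(request: dict) -> tuple:
    """Hypothetical helper: pick out the settings the planning rule covers."""
    thinking = request.get("thinking", {})
    # Top-level effort is sent as output_config.effort.
    effort = request.get("output_config", {}).get("effort")
    # `display` is left out because changing it keeps the cache.
    return (thinking.get("type"), thinking.get("budget_tokens"), effort)


def may_invalidate_cache(previous: dict, current: dict) -> bool:
    """Hypothetical helper: flag any change to type, budget, or effort."""
    return cache_settings(previous) != cache_settings(current)


base = {"thinking": {"type": "adaptive"}, "output_config": {"effort": "medium"}}
new_display = {**base, "thinking": {**base["thinking"], "display": "summarized"}}
new_effort = {**base, "output_config": {"effort": "high"}}

print(may_invalidate_cache(base, new_display))  # False
print(may_invalidate_cache(base, new_effort))  # True
```

The check is deliberately cautious. It doesn’t know each model’s defaults, so it also flags a setting that’s passed explicitly at its default value.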

### How thinking blocks are cached

* A thinking block can’t have `cache_control`. It’s cached as part of the content that comes before a later breakpoint.
* In a tool loop, the history, including its thinking blocks, is cached when you send the request that has the tool results.
* Cached thinking blocks count as input tokens when they’re read from the cache, even though you don’t see them again.
* Interleaved thinking puts blocks between tool calls, so stripping or dropping a block can invalidate more of the cache.
* Tasks with long thinking can outlast the 5-minute cache. The [1-hour cache duration](https://platform.claude.com/docs/en/build-with-claude/prompt-caching#1-hour-cache-duration) keeps cache hits across those longer gaps.
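A minimal sketch of placing a breakpoint in a tool loop follows. The hypothetical helper `add_breakpoint` skips thinking blocks and marks the last other block, so the earlier thinking falls inside the cached content. The `{"type": "ephemeral", "ttl": "1h"}` value is an assumption to check against the prompt caching page, and the tool name, ID, and signature are placeholders.

```python
import copy

THINKING_TYPES = {"thinking", "redacted_thinking"}


def add_breakpoint(messages: list[dict], ttl: str = "1h") -> list[dict]:
    """Hypothetical helper: mark the last block that isn't a thinking block."""
    marked = copy.deepcopy(messages)  # leave the stored history unchanged
    for message in reversed(marked):
        # Turn plain string content into a text block so it can be marked.
        if isinstance(message["content"], str):
            message["content"] = [{"type": "text", "text": message["content"]}]
        for block in reversed(message["content"]):
            if block["type"] not in THINKING_TYPES:
                # Assumption: this is the shape for the 1-hour duration.
                block["cache_control"] = {"type": "ephemeral", "ttl": ttl}
                return marked
    raise ValueError("no block can take a cache breakpoint")


# Placeholder history: the tool name, ID, and signature are made up.
history = [
    {"role": "user", "content": "What's the weather in Paris?"},
    {
        "role": "assistant",
        "content": [
            {"type": "thinking", "thinking": "", "signature": "placeholder"},
            {
                "type": "tool_use",
                "id": "tool_1",
                "name": "get_weather",
                "input": {"city": "Paris"},
            },
        ],
    },
    {
        "role": "user",
        "content": [
            {"type": "tool_result", "tool_use_id": "tool_1", "content": "Sunny"}
        ],
    },
]

marked = add_breakpoint(history)
```

Here the breakpoint lands on the `tool_result` block, which comes after the thinking block.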

### On a model that strips earlier thinking

A user message that isn’t a tool result removes all earlier thinking blocks, so the cache misses from the first removed block onward. Suppose you send this request:

```text As sent wrap
User:      What's the weather in Paris?
Assistant: [thinking 1] [tool_use]
User:      [tool_result, cache breakpoint]
Assistant: [thinking 2] [text]
User:      [text, cache breakpoint]
```

The API processes it as if the thinking blocks were never there:

```text As processed wrap
User:      What's the weather in Paris?
Assistant: [tool_use]
User:      [tool_result, cache breakpoint]
Assistant: [text]
User:      [text, cache breakpoint]
```

## More on thinking

<CardGroup cols={2}>
  <Card title="Thinking" icon="brain" href="https://platform.claude.com/docs/en/build-with-claude/thinking">
    Let Claude reason through a problem before it answers, and choose how much of that reasoning you see.
  </Card>

  <Card title="Pricing" icon="coins" href="https://platform.claude.com/docs/en/build-with-claude/thinking/pricing">
    How thinking tokens are billed, where the response reports them, and how to limit what thinking costs.
  </Card>

  <Card title="Troubleshooting" icon="tool" href="https://platform.claude.com/docs/en/build-with-claude/thinking-troubleshooting">
    Fix empty or missing thinking blocks, cut-off answers, lost cache hits, and errors about thinking blocks.
  </Card>

  <Card title="FAQ" icon="help" href="https://platform.claude.com/docs/en/build-with-claude/thinking/faq">
    Short answers about what thinking shows, what it costs, and what to store and send back.
  </Card>
</CardGroup>

## More reference

<CardGroup cols={2}>
  <Card title="Thinking configuration" icon="file" href="https://platform.claude.com/docs/en/build-with-claude/thinking/reference/configuration">
    The `thinking` field, what each model does with each value, display defaults, and the limits that apply with thinking.
  </Card>

  <Card title="Thinking blocks" icon="file" href="https://platform.claude.com/docs/en/build-with-claude/thinking/reference/blocks">
    The thinking and redacted thinking blocks in a response, their summaries and signatures, how they stream, and how to send them back.
  </Card>

  <Card title="Thinking with tool use" icon="file" href="https://platform.claude.com/docs/en/build-with-claude/thinking/reference/tool-use">
    How thinking works in a tool loop: the blocks to send back, changes during a turn, tool choice, and where thinking appears.
  </Card>
</CardGroup>

## Examples

<CardGroup cols={2}>
  <Card title="Streaming thinking summaries" icon="lightbulb" href="https://platform.claude.com/docs/en/build-with-claude/thinking/examples/streaming-thinking-summaries">
    Show a summary of Claude’s thinking as it arrives, and then the answer.
  </Card>

  <Card title="Build an agent that thinks across tool calls" icon="graduation-cap" href="https://platform.claude.com/docs/en/build-with-claude/thinking/examples/think-with-tools-across-turns">
    Build a small inventory agent that reasons between tool calls and keeps its reasoning from one turn to the next.
  </Card>
</CardGroup>