---
title: Thinking reference
url: https://platform.claude.com/docs/en/build-with-claude/thinking/reference
description: Look up the fields, rules, and limits of thinking.
---

For what thinking is and how to use it, see [Thinking](https://platform.claude.com/docs/en/build-with-claude/thinking).

<CardGroup cols={2}>
  <Card title="Thinking configuration" icon="file" href="https://platform.claude.com/docs/en/build-with-claude/thinking/reference/configuration">
    The `thinking` field, how each model handles each value, display defaults, and the limits that apply when you use thinking.
  </Card>

  <Card title="Thinking blocks" icon="file" href="https://platform.claude.com/docs/en/build-with-claude/thinking/reference/blocks">
    The thinking and redacted thinking blocks in a response, their summaries and signatures, how they stream, and how to send them back.
  </Card>

  <Card title="Thinking with tool use" icon="file" href="https://platform.claude.com/docs/en/build-with-claude/thinking/reference/tool-use">
    How thinking works in a tool loop, including which blocks to send back, changes during a turn, tool choice, and where thinking appears.
  </Card>

  <Card title="Thinking context and caching" icon="file" href="https://platform.claude.com/docs/en/build-with-claude/thinking/reference/context-and-caching">
    Which earlier thinking blocks each model keeps, how thinking counts against the context window, and what invalidates the prompt cache.
  </Card>

  <Card title="Progress updates reference" icon="file" href="https://platform.claude.com/docs/en/build-with-claude/thinking/progress-updates/reference">
    Which models write progress updates, where the blocks appear, how they stream, and how to handle responses that stop early.
  </Card>

  <Card title="Extended thinking reference" icon="file" href="https://platform.claude.com/docs/en/build-with-claude/extended-thinking/reference">
    Budget rules, model support, interleaving, turn structure, and caching for extended thinking.
  </Card>
</CardGroup>