---
title: Thinking with tool use
url: https://platform.claude.com/docs/en/build-with-claude/thinking/reference/tool-use
description: How thinking works in a tool loop, with the blocks to send back, changes during a turn, tool choice, and where thinking appears.
featureMetadata:
  status: stable
  zdr:
    eligibility: eligible
    note: Restrictions apply to [Covered Models](https://platform.claude.com/docs/en/manage-claude/api-and-data-retention#model-specific-data-retention-requirements).
  supportedModels:
    - claude-fable-5-2
    - claude-mythos-5-2
    - claude-fable-5-1
    - claude-mythos-5-1
    - claude-fable-5
    - claude-mythos-5
    - claude-mythos-preview
    - claude-opus-5-6
    - claude-opus-5-5
    - claude-opus-5
    - claude-sonnet-5-6
    - claude-sonnet-5-5
    - claude-sonnet-5
    - claude-haiku-5-5
    - claude-haiku-4-5-20251001
    - claude-opus-4-8
    - claude-opus-4-7
    - claude-opus-4-6
    - claude-sonnet-4-6
    - claude-opus-4-5-20251101
  supportedPlatforms:
    Claude API: stable
    Amazon Bedrock: stable
    Amazon Bedrock (bedrock-runtime): stable
    Claude Platform on AWS: stable
    Claude Models on Google Cloud (Anthropic managed): stable
    Claude Models on Google Cloud (Google managed): stable
    Microsoft Foundry: stable
---

## One assistant turn

A tool loop is one assistant turn, however many requests it takes. The turn ends when Claude gives its full response. A user message that holds tool results continues the turn.

```text One turn in two requests wrap
User:      What's the weather in Paris?
Assistant: [thinking] [tool_use: get_weather]
User:      [tool_result: 20°C, sunny]
Assistant: [thinking] [text: It's 20°C and sunny in Paris.]
```

Either `thinking` block can be missing, because Claude decides for each request whether it needs to think.
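
A minimal sketch of how code can tell turns from requests, assuming messages are plain dictionaries in the Messages API shape. The helper names `continues_turn` and `count_turns` and the ID `toolu_example` are hypothetical.

```python
def continues_turn(message: dict) -> bool:
    """Hypothetical helper: True for a user message that holds tool results."""
    content = message["content"]
    if message["role"] != "user" or isinstance(content, str):
        return False
    return any(block["type"] == "tool_result" for block in content)


def count_turns(messages: list) -> int:
    """Hypothetical helper: count the user messages that start a new turn."""
    return sum(
        1 for m in messages if m["role"] == "user" and not continues_turn(m)
    )


# The weather exchange, with thinking left out because either block can be missing.
messages = [
    {"role": "user", "content": "What's the weather in Paris?"},
    {
        "role": "assistant",
        "content": [
            {
                "type": "tool_use",
                "id": "toolu_example",  # placeholder ID
                "name": "get_weather",
                "input": {"location": "Paris"},
            }
        ],
    },
    {
        "role": "user",
        "content": [
            {
                "type": "tool_result",
                "tool_use_id": "toolu_example",
                "content": "20°C, sunny",
            }
        ],
    },
    {
        "role": "assistant",
        "content": [{"type": "text", "text": "It's 20°C and sunny in Paris."}],
    },
]

# Each assistant message is the response to one request.
requests = sum(1 for m in messages if m["role"] == "assistant")
print(count_turns(messages), requests)  # 1 2
```

The check looks for `tool_result` blocks, not `thinking` blocks, so it gives the same count whether or not Claude thought.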

## Blocks to send back

When you return a tool result, send back the complete assistant message, with every `thinking` and `redacted_thinking` block in its original order. Claude is continuing the same response, so it needs the reasoning that led to the call.

```json Request
{
  "messages": [
    { "role": "user", "content": "What's the weather in Paris?" },
    {
      "role": "assistant",
      "content": [
        {
          "type": "thinking",
          "thinking": "",
          "signature": "EqMBCkYICxIM..."
        },
        {
          "type": "tool_use",
          "id": "toolu_01CswdEQBMshySk6Y9DFKrfq",
          "name": "get_weather",
          "input": { "location": "Paris" }
        }
      ]
    },
    {
      "role": "user",
      "content": [
        {
          "type": "tool_result",
          "tool_use_id": "toolu_01CswdEQBMshySk6Y9DFKrfq",
          "content": "20°C, sunny"
        }
      ]
    }
  ]
}
```
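
One way to build that `messages` array, sketched with plain dictionaries and no network call. The names `append_tool_results` and `run_tool` are hypothetical, the weather tool is a stub, and the signature is the truncated value from the request, so it isn’t valid to send.

```python
import copy


def run_tool(name: str, tool_input: dict) -> str:
    """Hypothetical stub: real code would dispatch to your own tools."""
    if name == "get_weather":
        return "20°C, sunny"
    raise ValueError(f"unknown tool: {name}")


def append_tool_results(messages: list, assistant_content: list) -> list:
    """Hypothetical helper: return the messages for the next request."""
    results = [
        {
            "type": "tool_result",
            "tool_use_id": block["id"],
            "content": run_tool(block["name"], block["input"]),
        }
        for block in assistant_content
        if block["type"] == "tool_use"
    ]
    return messages + [
        # Copy every block, with no filter on type, so the order is unchanged.
        {"role": "assistant", "content": copy.deepcopy(assistant_content)},
        {"role": "user", "content": results},
    ]


history = [{"role": "user", "content": "What's the weather in Paris?"}]
response_content = [
    {"type": "thinking", "thinking": "", "signature": "EqMBCkYICxIM..."},
    {
        "type": "tool_use",
        "id": "toolu_01CswdEQBMshySk6Y9DFKrfq",
        "name": "get_weather",
        "input": {"location": "Paris"},
    },
]

next_messages = append_tool_results(history, response_content)
print([m["role"] for m in next_messages])  # ['user', 'assistant', 'user']
```

The type filter only selects the calls to run. It never touches the content that goes back, so a `thinking` block with empty text is kept too.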

| What your code does | Result |
| ----- | ----- |
| Sends the message unchanged | Claude continues from its reasoning. |
| Edits, reorders, or drops some blocks in a run of consecutive thinking blocks | The API returns a 400 error. |
| Drops all the thinking blocks | Claude loses that reasoning, even when there’s no error. |
| Keeps `thinking` and drops `redacted_thinking` | The turn is incomplete and can return a 400 error. |
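
A local check can catch these cases before a request goes out. This sketch compares the content you received with the content you plan to send. It isn’t the API’s validation logic. The name `describe_resend`, its labels, and the block values are hypothetical, and the `data` field on `redacted_thinking` is an assumption.

```python
THINKING_TYPES = ("thinking", "redacted_thinking")


def thinking_blocks(content: list) -> list:
    """Return the thinking blocks of both types, in order."""
    return [b for b in content if b["type"] in THINKING_TYPES]


def describe_resend(received: list, resent: list) -> str:
    """Hypothetical helper: name the table row that the resent content matches."""
    if resent == received:
        return "unchanged"
    original, kept = thinking_blocks(received), thinking_blocks(resent)
    if kept == original:
        # Thinking blocks match each other, so the difference is elsewhere.
        return "other change"
    if not kept:
        return "all thinking dropped"
    if kept == [b for b in original if b["type"] == "thinking"]:
        return "redacted_thinking dropped"
    return "thinking edited, reordered, or partly dropped"


# Placeholder values. The "data" field name is an assumption.
received = [
    {"type": "thinking", "thinking": "", "signature": "placeholder"},
    {"type": "redacted_thinking", "data": "placeholder"},
    {"type": "tool_use", "id": "toolu_example", "name": "get_weather", "input": {}},
]

# A common bug: an allowlist that forgets redacted_thinking.
filtered = [b for b in received if b["type"] in ("thinking", "text", "tool_use")]
print(describe_resend(received, filtered))  # redacted_thinking dropped
```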

For the rules that apply to other turns, see [Send thinking blocks back](https://platform.claude.com/docs/en/build-with-claude/thinking/reference/blocks#send-thinking-blocks-back) in Thinking blocks. For working code, follow [Build an agent that thinks across tool calls](https://platform.claude.com/docs/en/build-with-claude/thinking/examples/think-with-tools-across-turns). The [tool runner](https://platform.claude.com/docs/en/agents-and-tools/tool-use/tool-runner) sends the blocks back for you.

## Changes during a turn

A turn runs with one thinking setting. Finish the turn, then change `thinking` for the next one.

If the setting changes between a tool call and its result, the API doesn’t return an error. It serves that request with thinking off and can strip thinking blocks that would leave the turn invalid. To confirm whether Claude thought, look for `thinking` blocks in the response. Changing the setting also causes a cache miss on cached messages.
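
Because a mid-turn change doesn’t raise an error, it can help to hold the change in your own code until the turn ends. A minimal sketch, where `ThinkingSetting` and `has_thinking` are hypothetical names and the `{"type": ...}` shape of the `thinking` value is an assumption.

```python
class ThinkingSetting:
    """Hypothetical helper: defer a thinking change to the start of the next turn."""

    def __init__(self, value: dict):
        self.current = value
        self.pending = None

    def change(self, value: dict) -> None:
        """Record a new value without applying it."""
        self.pending = value

    def for_request(self, sends_tool_results: bool) -> dict:
        """Return the value to send. Requests with tool results keep the old one."""
        if not sends_tool_results and self.pending is not None:
            self.current, self.pending = self.pending, None
        return self.current


def has_thinking(content: list) -> bool:
    """Hypothetical helper: True if the response holds a thinking block."""
    return any(block["type"] == "thinking" for block in content)


# Assumption: the thinking value is an object with a "type" field.
setting = ThinkingSetting({"type": "adaptive"})
first = setting.for_request(sends_tool_results=False)

setting.change({"type": "disabled"})  # requested while a tool is running
mid_turn = setting.for_request(sends_tool_results=True)
next_turn = setting.for_request(sends_tool_results=False)

print(first["type"], mid_turn["type"], next_turn["type"])
# adaptive adaptive disabled
```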

## Tool choice

| `tool_choice` | Adaptive thinking | Extended thinking (deprecated) |
| ----- | ----- | ----- |
| `auto`, `none` | Works | Works |
| `any`, `tool` | Works, except on models that don’t support forced tool use. The response starts with the tool call and has no thinking block. | 400 error |

The [models that don’t support forced tool use](https://platform.claude.com/docs/en/agents-and-tools/tool-use/define-tools#forcing-tool-use) reject `any` and `tool` on every request. To let Claude think before a call, use `auto` and say in the prompt when to call the tool. To guarantee the shape of the tool input, use [strict tool use](https://platform.claude.com/docs/en/agents-and-tools/tool-use/strict-tool-use). To guarantee the shape of the answer, use [structured outputs](https://platform.claude.com/docs/en/build-with-claude/structured-outputs).
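
These rules can be written as a small lookup to run before a request. In this sketch, `tool_choice_outcome` and its return strings are hypothetical, `"adaptive"` and `"extended"` are labels for the table columns rather than API values, and `supports_forced` is a flag you set yourself from the linked model list.

```python
def tool_choice_outcome(choice: str, thinking: str, supports_forced: bool) -> str:
    """Hypothetical helper: predict the outcome of a tool_choice and thinking pair."""
    if thinking not in ("adaptive", "extended"):  # column labels, not API values
        raise ValueError(f"unknown thinking label: {thinking}")
    if choice in ("auto", "none"):
        return "works"
    if choice not in ("any", "tool"):
        raise ValueError(f"unknown tool_choice: {choice}")
    # From here on, the request forces tool use.
    if not supports_forced or thinking == "extended":
        return "rejected"
    return "works, no thinking block"


print(tool_choice_outcome("auto", "extended", True))   # works
print(tool_choice_outcome("tool", "adaptive", True))   # works, no thinking block
print(tool_choice_outcome("any", "adaptive", False))   # rejected
```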

## Where thinking appears

| Thinking type | Before the first call | After a tool result |
| ----- | ----- | ----- |
| Adaptive | When the request calls for it | When the result calls for it, on every model that has adaptive thinking |
| Extended (deprecated) | Always | Only with a beta. See [Interleaving by model](https://platform.claude.com/docs/en/build-with-claude/extended-thinking/reference#interleaving-by-model) in Extended thinking reference. |
| `"between_tools"` | No reasoning | No reasoning. Progress updates come back with text. |
| `"disabled"` | None | None |

* [Interleaved thinking](https://platform.claude.com/docs/en/build-with-claude/thinking/interleaved) changes where thinking blocks appear. Claude can chain tool calls with or without it.

* Interleaved thinking covers client tools and [server tools](https://platform.claude.com/docs/en/agents-and-tools/tool-use/server-tools). With server tools, one response can hold several tool calls with thinking blocks between them.

* Reasoning between tool calls always appears in thinking blocks on these models:

  * Claude Fable 5.2, Claude Fable 5.1, and Claude Fable 5
  * Claude Mythos 5.2, Claude Mythos 5.1, Claude Mythos 5, and Claude Mythos Preview
  * Claude Opus 5.6, Claude Opus 5.5, Claude Opus 5, Claude Opus 4.8, and Claude Opus 4.7
  * Claude Sonnet 5.6 and Claude Sonnet 5.5

* A remark that Claude makes before a call arrives as a `text` block or, on some models, as a [progress update](https://platform.claude.com/docs/en/build-with-claude/thinking/progress-updates/reference) in a `thinking` block.

* The first request after user input typically has most of the reasoning. A request that only processes tool results can skip thinking at any effort level, including `xhigh` and `max`.
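
Thinking can come before a call, between calls, or not at all, so parsing code shouldn’t rely on a block’s position. A minimal sketch that lists what precedes each call. The name `blocks_before_calls` is hypothetical, the blocks are trimmed to the fields the sketch reads, and the server tool block types and the `web_search` name are assumptions.

```python
LEAD_IN_TYPES = ("thinking", "redacted_thinking", "text")
CALL_TYPES = ("tool_use", "server_tool_use")  # server type name is an assumption


def blocks_before_calls(content: list) -> list:
    """Hypothetical helper: pair each call with the block types since the last call."""
    pairs, pending = [], []
    for block in content:
        if block["type"] in LEAD_IN_TYPES:
            pending.append(block["type"])
        elif block["type"] in CALL_TYPES:
            pairs.append((block["name"], pending))
            pending = []
        # Other blocks, such as server tool results, are skipped.
    return pairs


# One response with thinking between a server tool call and a client tool call.
interleaved = [
    {"type": "thinking"},
    {"type": "server_tool_use", "name": "web_search"},  # assumed type and name
    {"type": "web_search_tool_result"},  # assumed type
    {"type": "thinking"},
    {"type": "text"},
    {"type": "tool_use", "name": "get_weather"},
]
# One response that skips thinking.
no_thinking = [{"type": "tool_use", "name": "get_weather"}]

print(blocks_before_calls(interleaved))
# [('web_search', ['thinking']), ('get_weather', ['thinking', 'text'])]
print(blocks_before_calls(no_thinking))
# [('get_weather', [])]
```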

## Limits and cost in a loop

* `max_tokens` applies to each request, so it doesn’t bound the whole turn. A [task budget](https://platform.claude.com/docs/en/build-with-claude/task-budgets) gives Claude a target for the turn.
* On every model, thinking from earlier requests in the turn stays in the context and is billed as input.
* Thinking blocks are cached with the tool results that follow them. For the rules, see [Prompt caching](https://platform.claude.com/docs/en/build-with-claude/thinking/reference/context-and-caching#prompt-caching) in Thinking context and caching.
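
To bound a turn on the client, one option is to cap the number of requests and add up usage as the loop runs. In this sketch, `run_turn`, `send`, and `max_requests` are hypothetical, the `stop_reason` and `usage` field names are assumptions about the response shape, and the token counts are made up. Cache usage is ignored.

```python
from typing import Callable


def run_turn(send: Callable[[], dict], max_requests: int) -> dict:
    """Hypothetical helper: loop until the turn ends or the request cap is hit."""
    totals = {"requests": 0, "input_tokens": 0, "output_tokens": 0}
    for _ in range(max_requests):
        response = send()  # stands in for one API request
        totals["requests"] += 1
        # Assumed field names. Cache-related usage fields aren't counted.
        totals["input_tokens"] += response["usage"]["input_tokens"]
        totals["output_tokens"] += response["usage"]["output_tokens"]
        if response["stop_reason"] != "tool_use":
            break
    return totals


# Made-up counts. The second input is larger because it includes the first
# response, thinking included, and the tool result.
responses = iter([
    {"stop_reason": "tool_use", "usage": {"input_tokens": 400, "output_tokens": 350}},
    {"stop_reason": "end_turn", "usage": {"input_tokens": 780, "output_tokens": 60}},
])

max_tokens, max_requests = 4096, 5
totals = run_turn(lambda: next(responses), max_requests)
output_ceiling = max_tokens * max_requests  # worst case for the whole turn

print(totals)  # {'requests': 2, 'input_tokens': 1180, 'output_tokens': 410}
print(output_ceiling)  # 20480
```

With the cap in place, output for the turn can’t exceed `max_tokens` times the number of requests allowed.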

## More on thinking

<CardGroup cols={2}>
  <Card title="Thinking" icon="brain" href="https://platform.claude.com/docs/en/build-with-claude/thinking">
    Let Claude reason through a problem before it answers, and choose how much of that reasoning you see.
  </Card>

  <Card title="Pricing" icon="coins" href="https://platform.claude.com/docs/en/build-with-claude/thinking/pricing">
    How thinking tokens are billed, where the response reports them, and how to limit what thinking costs.
  </Card>

  <Card title="Troubleshooting" icon="tool" href="https://platform.claude.com/docs/en/build-with-claude/thinking-troubleshooting">
    Fix empty or missing thinking blocks, cut-off answers, lost cache hits, and errors about thinking blocks.
  </Card>

  <Card title="FAQ" icon="help" href="https://platform.claude.com/docs/en/build-with-claude/thinking/faq">
    Short answers about what thinking shows, what it costs, and what to store and send back.
  </Card>
</CardGroup>

## More reference

<CardGroup cols={2}>
  <Card title="Thinking configuration" icon="file" href="https://platform.claude.com/docs/en/build-with-claude/thinking/reference/configuration">
    The `thinking` field, what each model does with each value, display defaults, and the limits that apply with thinking.
  </Card>

  <Card title="Thinking blocks" icon="file" href="https://platform.claude.com/docs/en/build-with-claude/thinking/reference/blocks">
    The thinking and redacted thinking blocks in a response, their summaries and signatures, how they stream, and how to send them back.
  </Card>

  <Card title="Thinking context and caching" icon="file" href="https://platform.claude.com/docs/en/build-with-claude/thinking/reference/context-and-caching">
    Which earlier thinking blocks each model keeps, how thinking counts against the context window, and what invalidates the prompt cache.
  </Card>
</CardGroup>

## Examples

<CardGroup cols={2}>
  <Card title="Streaming thinking summaries" icon="lightbulb" href="https://platform.claude.com/docs/en/build-with-claude/thinking/examples/streaming-thinking-summaries">
    Show a summary of Claude’s thinking as it arrives, and then the answer.
  </Card>

  <Card title="Build an agent that thinks across tool calls" icon="graduation-cap" href="https://platform.claude.com/docs/en/build-with-claude/thinking/examples/think-with-tools-across-turns">
    Build a small inventory agent that reasons between tool calls and keeps its reasoning from one turn to the next.
  </Card>
</CardGroup>
